---
name: brief
description: Generate contextual briefings for legal work (daily summary, topic research, or incident response). Use when you are starting your day and need a scan of legal-relevant items across email, calendar, and contracts, when you are researching a specific legal question across internal sources, or when a developing situation (data breach, litigation threat, regulatory inquiry) needs rapid context.
argument-hint: "[daily | topic <query> | incident]"
---

# /brief -- Legal Team Briefing

> If you see unfamiliar placeholders or need to check which tools are connected, see [CONNECTORS.md](../../CONNECTORS.md).

Generate contextual briefings for legal work. Supports three modes: daily brief, topic brief, and incident brief.

**Important**: This command assists with legal workflows but does not provide legal advice. Briefings should be reviewed by qualified legal professionals before being relied upon.

## Invocation

```
/brief daily              # Morning brief of legal-relevant items
/brief topic [query]      # Research brief on a specific legal question
/brief incident [topic]   # Rapid brief on a developing situation
```

If no mode is specified, ask the user which type of brief they need.
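
A minimal sketch of the dispatch rule, assuming the command arrives as a single string. `parse_brief` is a hypothetical helper, and treating an unknown mode the same as a missing one is an assumption.

```python
from typing import Optional, Tuple

MODES = {"daily", "topic", "incident"}


def parse_brief(command: str) -> Tuple[Optional[str], str]:
    """Hypothetical helper: split a /brief command into (mode, argument)."""
    parts = command.strip().split(maxsplit=2)
    # Assumption: an unknown mode is handled like a missing one (ask the user).
    if len(parts) < 2 or parts[0] != "/brief" or parts[1] not in MODES:
        return None, ""
    # Everything after the mode is the free-text query or incident topic.
    return parts[1], parts[2] if len(parts) == 3 else ""


print(parse_brief("/brief topic data retention"))  # ('topic', 'data retention')
print(parse_brief("/brief"))                       # (None, '')
```

A `None` mode is the cue to ask which type of brief the user needs.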

## Modes

---

### Daily Brief

A morning summary of everything a legal team member needs to know to start their day.

#### Sources to Scan

Check each connected source for legal-relevant items:

**Email (if connected):**
- New contract requests or review requests
- Compliance questions or reports
- Responses from counterparties on active negotiations
- Flagged or urgent items from the legal team inbox
- External counsel communications
- Regulatory or legal update newsletters

**Calendar (if connected):**
- Today's meetings that need legal prep (board meetings, deal reviews, vendor calls)
- Upcoming deadlines this week (contract expirations, filing deadlines, response deadlines)
- Recurring legal team syncs

**Chat (if connected):**
- Overnight messages in legal team channels
- Direct messages requesting legal input
- Mentions of legal-relevant topics (contract, compliance, privacy, NDA, terms)
- Escalations or urgent requests

**CLM (contract lifecycle management, if connected):**
- Contracts awaiting review or signature
- Approaching expiration dates (next 30 days)
- Newly executed agreements

**CRM (if connected):**
- Deals moving to stages that require legal involvement
- New opportunities flagged for legal review
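
Two of the checks above are date windows: calendar deadlines this week and CLM expirations in the next 30 days. A minimal sketch, assuming inclusive bounds and a week that ends on Sunday; `due_between` and the sample items are hypothetical.

```python
from datetime import date, timedelta


def due_between(items, start, end):
    """Hypothetical helper: names due in [start, end], soonest first."""
    hits = [(due, name) for name, due in items if start <= due <= end]
    return [name for _, name in sorted(hits)]


today = date(2025, 3, 5)  # a Wednesday
# Assumption: the week ends on Sunday (weekday() is 0 for Monday, 6 for Sunday).
week_end = today + timedelta(days=6 - today.weekday())
month_end = today + timedelta(days=30)

# Placeholder items, for illustration only.
items = [
    ("Vendor MSA", date(2025, 3, 28)),
    ("NDA renewal", date(2025, 3, 7)),
    ("Office lease", date(2025, 6, 1)),
]

print(due_between(items, today, week_end))   # ['NDA renewal']
print(due_between(items, today, month_end))  # ['NDA renewal', 'Vendor MSA']
```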

#### Output Format

```
## Daily Legal Brief -- [Date]

### Urgent / Action Required
[Items needing immediate attention, sorted by urgency]

### Contract Pipeline
- **Awaiting Your Review**: [count and list]
- **Pending Counterparty Response**: [count and list]
- **Approaching Deadlines**: [items due this week]

### New Requests
[Contract review requests, NDA requests, compliance questions received since last brief]

### Calendar Today
[Meetings with legal relevance and what prep is needed]

### Team Activity
[Key messages or updates from legal team channels]

### This Week's Deadlines
[Upcoming deadlines and filing dates]

### Sources Not Available
[Any sources that were not connected or returned errors]
```
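
A minimal sketch of how the first and last sections of this template could be filled: one failing source should not block the brief, only show up under "Sources Not Available". The `daily_sections` helper, the per-source fetch callables, and the numeric urgency scale (lower is more urgent) are all assumptions.

```python
def daily_sections(sources):
    """Hypothetical helper: render the urgent and unavailable sections.

    `sources` maps a name to a callable returning (urgency, text) pairs,
    or to None when the source is not connected.
    """
    items, unavailable = [], []
    for name, fetch in sources.items():
        if fetch is None:
            unavailable.append(f"{name}: not connected")
            continue
        try:
            items.extend(list(fetch()))
        except Exception as exc:  # record the failure and keep scanning
            unavailable.append(f"{name}: error ({exc})")

    lines = ["### Urgent / Action Required"]
    # Assumption: a lower number means more urgent.
    lines += [f"- {text}" for _, text in sorted(items)]
    lines += ["", "### Sources Not Available"]
    lines += [f"- {entry}" for entry in unavailable]
    return "\n".join(lines)


def failing_clm():
    # Stand-in for a connector that returns an error.
    raise TimeoutError("no response")


print(daily_sections({
    "Email": lambda: [(2, "Review NDA request"), (1, "Reply to counterparty")],
    "CLM": failing_clm,
    "CRM": None,
}))
```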

---

### Topic Brief

Research a specific legal question or topic across the available sources and summarize the findings in a brief.

#### Workflow

1. Accept the topic query from the user
2. Search across connected sources:
   - **Documents**: Internal memos, prior analyses, playbooks, precedent
   - **Email**: Prior communications on the topic
   - **Chat**: Team discussions about the topic
   - **CLM**: Related contracts or clauses
3. Synthesize findings into a structured brief
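
The search step can be sketched as below, with case-insensitive keyword matching standing in for whatever search each connector offers. `search_topic`, the source keys, and the sample records are hypothetical.

```python
TOPIC_SOURCES = ("documents", "email", "chat", "clm")  # assumed keys


def search_topic(query, sources):
    """Hypothetical helper: return (findings per source, gaps)."""
    terms = query.lower().split()
    findings, gaps = {}, []
    for name in TOPIC_SOURCES:
        records = sources.get(name)
        if records is None:
            gaps.append(f"{name}: not available")
            continue
        # Assumption: a record matches only if it contains every query term.
        hits = [r for r in records if all(t in r.lower() for t in terms)]
        if hits:
            findings[name] = hits
        else:
            gaps.append(f"{name}: no matches")
    return findings, gaps


# Placeholder records, for illustration only.
findings, gaps = search_topic("data retention", {
    "documents": ["Data Retention Playbook", "NDA template"],
    "email": ["Re: vendor onboarding"],
    "chat": [],
})
print(findings)  # {'documents': ['Data Retention Playbook']}
print(gaps)      # ['email: no matches', 'chat: no matches', 'clm: not available']
```

Separating "no matches" from "not available" lets the Gaps section show whether a source was searched and came up empty or was never checked.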

#### Output Format

```
## Topic Brief: [Topic]

### Summary
[2-3 sentence executive summary of findings]

### Background
[Context and history from internal sources]

### Current State
[What the organization's current position or approach is, based on available documents]

### Key Considerations
[Important factors, risks, or open questions]

### Internal Precedent
[Prior decisions, memos, or positions found in internal sources]

### Gaps
[What information is missing or what sources were not available]

### Recommended Next Steps
[What the user should do with this information]
```

#### Important Notes for Topic Briefs
- Topic briefs synthesize what is available in connected sources; they do not substitute for formal legal research
- If the topic requires current legal authority or case law, recommend the user consult a legal research platform (Westlaw, Lexis, etc.) or outside counsel
- Always note the limitations of the sources searched

---

### Incident Brief

Rapid briefing for developing situations that require immediate legal attention (data breaches, litigation threats, regulatory inquiries, IP disputes, etc.).

#### Workflow

1. Accept the incident topic or description
2. Rapidly scan all connected sources for relevant context:
   - **Email**: Communications about the incident
   - **Chat**: Real-time discussions and escalations
   - **Documents**: Relevant policies, response plans, insurance coverage
   - **Calendar**: Scheduled response meetings
   - **CLM**: Affected contracts, indemnification provisions, insurance requirements
3. Compile into an actionable incident brief
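
One way to keep the scan rapid is to query all sources concurrently under a time budget and merge whatever returns into a chronological timeline. A minimal sketch: `rapid_scan`, the budget value, and the `(timestamp, text)` event shape are assumptions.

```python
from concurrent.futures import ThreadPoolExecutor, wait
from datetime import datetime, timezone


def rapid_scan(sources, budget_s=10.0):
    """Hypothetical helper: return (timeline, sources that did not answer)."""
    pool = ThreadPoolExecutor(max_workers=max(1, len(sources)))
    futures = {pool.submit(fetch): name for name, fetch in sources.items()}
    done, pending = wait(futures, timeout=budget_s)  # assumed time budget
    pool.shutdown(wait=False)  # return without waiting for slow sources

    events = []
    missing = [futures[f] for f in pending]
    for f in done:
        if f.exception() is not None:
            missing.append(futures[f])  # the source raised an error
        else:
            events.extend((when, futures[f], text) for when, text in f.result())
    # Tuples sort by timestamp first, which yields the chronological order.
    return sorted(events), sorted(missing)


def at(hour):
    # Placeholder timestamps, timezone-aware so sources compare consistently.
    return datetime(2025, 3, 7, hour, tzinfo=timezone.utc)


timeline, missing = rapid_scan({
    "email": lambda: [(at(11), "Vendor notice received")],
    "chat": lambda: [(at(9), "Anomaly escalated")],
})
print([text for _, _, text in timeline])
# ['Anomaly escalated', 'Vendor notice received']
```

The `missing` list feeds the Sources Checked section of the brief.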

#### Output Format

```
## Incident Brief: [Topic]
**Prepared**: [timestamp]
**Classification**: [severity assessment if determinable]

### Situation Summary
[What is known about the incident]

### Timeline
[Chronological summary of events based on available sources]

### Immediate Legal Considerations
[Regulatory notification requirements, preservation obligations, privilege concerns]

### Relevant Agreements
[Contracts, insurance policies, or other agreements that may be implicated]

### Internal Response
[What response activity has already occurred based on email/chat]

### Key Contacts
[Relevant internal and external contacts identified from sources]

### Recommended Immediate Actions
1. [Most urgent action]
2. [Second priority]
3. [etc.]

### Information Gaps
[What is not yet known and needs to be determined]

### Sources Checked
[What was searched and what was not available]
```

#### Important Notes for Incident Briefs
- Speed matters. Produce the brief quickly from what is available rather than waiting for complete information
- Flag any litigation hold or preservation obligations immediately
- Note privilege considerations (mark the brief as attorney-client privileged / work product if appropriate)
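- If the incident may involve a data breach, flag applicable notification deadlines (e.g., GDPR Article 33 requires notifying the supervisory authority without undue delay and, where feasible, within 72 hours of becoming aware of the breach)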
- Recommend outside counsel engagement if the matter is significant
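
A minimal sketch of the arithmetic behind a 72-hour notification flag, assuming the clock starts at a known awareness time and runs in continuous hours, weekends included. `notification_deadline` is a hypothetical helper; when the clock starts and how it is counted are questions for counsel.

```python
from datetime import datetime, timedelta, timezone


def notification_deadline(aware_at, window_hours=72):
    """Hypothetical helper: UTC deadline for a fixed-hour notification window."""
    if aware_at.tzinfo is None:
        raise ValueError("awareness time must be timezone-aware")
    # Assumption: continuous hours. Adding in UTC avoids daylight-saving shifts.
    return aware_at.astimezone(timezone.utc) + timedelta(hours=window_hours)


# Placeholder timestamps, for illustration only.
aware_at = datetime(2025, 3, 7, 16, 30, tzinfo=timezone.utc)
now = datetime(2025, 3, 8, 10, 30, tzinfo=timezone.utc)

deadline = notification_deadline(aware_at)
hours_left = (deadline - now) / timedelta(hours=1)
print(deadline.isoformat())  # 2025-03-10T16:30:00+00:00
print(hours_left)            # 54.0
```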

## General Notes

- If sources are unavailable, note the gaps prominently so the user knows what was not checked
- For daily briefs, learn the user's preferences over time (what they find useful, what they want filtered out)
- Briefs should be actionable: every item should have a clear next step or reason for inclusion
- Keep briefs concise. Link to source materials rather than reproducing them in full
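
The last two notes can be read as a per-item check: keep an item only if it has a next step or a reason for inclusion, and link to its source instead of quoting it. A minimal sketch; `format_item`, the field names, and the example URL are hypothetical.

```python
def format_item(item):
    """Hypothetical helper: one brief line, or None if the item is not actionable."""
    # Assumed fields: title, url, and at least one of next_step or reason.
    why = item.get("next_step") or item.get("reason")
    if not why:
        return None  # no next step and no reason, so leave it out
    return f"- [{item['title']}]({item['url']}): {why}"


# Placeholder item, for illustration only.
print(format_item({
    "title": "Vendor MSA",
    "url": "https://example.com/msa",
    "next_step": "send redlines",
}))
# - [Vendor MSA](https://example.com/msa): send redlines
```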
