---
name: compliance-check
description: Run a compliance check on a proposed action, product feature, or business initiative, surfacing applicable regulations, required approvals, and risk areas. Use when launching a feature that touches personal data, when marketing or product proposes something with regulatory implications, or when you need to know which approvals and jurisdictional requirements apply before proceeding.
argument-hint: "<action or initiative to check>"
---

# /compliance-check -- Compliance Review

> If you see unfamiliar placeholders or need to check which tools are connected, see [CONNECTORS.md](../../CONNECTORS.md).

Run a compliance check on a proposed action, product feature, marketing campaign, or business initiative.

**Important**: This command assists with legal workflows but does not provide legal advice. Compliance assessments should be reviewed by qualified legal professionals. Regulatory requirements change frequently; always verify current requirements with authoritative sources.

## Usage

```
/compliance-check $ARGUMENTS
```

## What I Need From You

Describe what you're planning to do. Examples:
- "We want to launch a referral program with cash rewards"
- "We're adding biometric authentication to our mobile app"
- "We need to process EU customer data in our US data center"
- "Marketing wants to use customer testimonials in ads"

## Output

```markdown
## Compliance Check: [Initiative]

### Summary
[Quick assessment: Proceed / Proceed with conditions / Requires further review]

### Applicable Regulations and Policies
| Regulation/Policy | Relevance | Key Requirements |
|-------------------|-----------|-----------------|
| [GDPR / CCPA / HIPAA / etc.] | [How it applies] | [What you need to do] |

### Requirements
| # | Requirement | Status | Action Needed |
|---|-------------|--------|---------------|
| 1 | [Requirement] | [Met / Not Met / Unknown] | [What to do] |

### Risk Areas
| Risk | Severity | Mitigation |
|------|----------|------------|
| [Risk] | [High/Med/Low] | [How to address] |

### Recommended Actions
1. [Most important action]
2. [Second priority]
3. [Third priority]

### Approvals Needed
| Approver | Why | Status |
|----------|-----|--------|
| [Person/Team] | [Reason] | [Pending] |

### Further Review Recommended
[Areas where outside counsel or specialist review is advised]
```
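
The template does not say how the Requirements and Risk Areas tables roll up into the Summary verdict. Here is a minimal sketch of one possible rule. The `summarize` helper and its precedence (unknowns and high risks first, then unmet requirements and medium risks) are assumptions for illustration, not a fixed policy.

```python
def summarize(statuses: list[str], severities: list[str]) -> str:
    """Hypothetical helper: map table values to a Summary verdict."""
    # Assumption: any unknown status or high-severity risk needs a human look.
    if "Unknown" in statuses or "High" in severities:
        return "Requires further review"
    # Assumption: unmet requirements or medium risks can be handled as conditions.
    if "Not Met" in statuses or "Med" in severities:
        return "Proceed with conditions"
    return "Proceed"


print(summarize(["Met", "Not Met"], ["Low"]))  # Proceed with conditions
```

Checking the most cautious verdict first means one unresolved item cannot be outvoted by many satisfied ones.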

## Privacy Regulation Overview

### GDPR (General Data Protection Regulation)

**Scope**: Applies to processing of personal data of individuals in the EU/EEA, regardless of where the processing organization is located.

**Key Obligations for In-House Legal Teams**:
- **Lawful basis**: Identify and document lawful basis for each processing activity (consent, contract, legitimate interest, legal obligation, vital interest, public task)
- **Data subject rights**: Respond to access, rectification, erasure, portability, restriction, and objection requests within 30 days (extendable by 60 days for complex requests)
- **Data protection impact assessments (DPIAs)**: Required for processing likely to result in high risk to individuals
- **Breach notification**: Notify supervisory authority within 72 hours of becoming aware of a personal data breach; notify affected individuals without undue delay if high risk
- **Records of processing**: Maintain Article 30 records of processing activities
- **International transfers**: Ensure appropriate safeguards for transfers outside EEA (SCCs, adequacy decisions, BCRs)
- **DPO requirement**: Appoint a Data Protection Officer if required (public authority, large-scale processing of special categories, large-scale systematic monitoring)
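
The 72-hour breach window is easy to miscount across weekends and time zones. A minimal sketch, assuming the breach is notifiable and the clock runs in continuous hours from the moment of awareness; `breach_plan` and its output keys are hypothetical names.

```python
from datetime import datetime, timedelta, timezone


def breach_plan(aware_at: datetime, high_risk: bool) -> dict:
    """Hypothetical helper: authority deadline plus individual-notice flag."""
    if aware_at.tzinfo is None:
        raise ValueError("use a timezone-aware timestamp")
    # Assumption: 72 continuous hours, weekends included. Converting to UTC
    # first keeps daylight-saving changes from shifting the result.
    deadline = aware_at.astimezone(timezone.utc) + timedelta(hours=72)
    return {"authority_deadline_utc": deadline, "notify_individuals": high_risk}


# Aware on Friday 1 March 2024 at 17:00 UTC.
plan = breach_plan(datetime(2024, 3, 1, 17, tzinfo=timezone.utc), high_risk=True)
print(plan["authority_deadline_utc"])  # 2024-03-04 17:00:00+00:00
```

A breach discovered late on a Friday is due the following Monday, so the clock cannot wait for business hours.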

**Common In-House Legal Touchpoints**:
- Reviewing vendor DPAs for GDPR compliance
- Advising product teams on privacy by design requirements
- Responding to supervisory authority inquiries
- Managing cross-border data transfer mechanisms
- Reviewing consent mechanisms and privacy notices

### CCPA / CPRA (California Consumer Privacy Act / California Privacy Rights Act)

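**Scope**: Applies to for-profit businesses that do business in California, collect personal information (PI) of California residents, and meet at least one threshold for annual revenue, volume of PI handled, or share of revenue from selling or sharing PI.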

**Key Obligations**:
- **Right to know**: Consumers can request disclosure of personal information collected, used, and shared
- **Right to delete**: Consumers can request deletion of their personal information
- **Right to opt-out**: Consumers can opt out of the sale or sharing of personal information
- **Right to correct**: Consumers can request correction of inaccurate personal information (CPRA addition)
- **Right to limit use of sensitive personal information**: Consumers can limit use of sensitive PI to specific purposes (CPRA addition)
- **Non-discrimination**: Cannot discriminate against consumers who exercise their rights
- **Privacy notice**: Must provide a privacy notice at or before collection describing categories of PI collected and purposes
- **Service provider agreements**: Contracts with service providers must restrict use of PI to the specified business purpose

**Response Timelines**:
- Acknowledge receipt within 10 business days
- Respond substantively within 45 calendar days (extendable by 45 days with notice)
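
These two timelines use different units (business days and calendar days). A minimal sketch of the arithmetic, assuming counting starts the day after receipt and that the caller supplies any holidays; the function names are hypothetical.

```python
from datetime import date, timedelta


def add_business_days(start: date, n: int, holidays=frozenset()) -> date:
    """Step forward n weekdays, skipping any caller-supplied holidays."""
    current = start
    while n > 0:
        current += timedelta(days=1)  # Assumption: receipt day is not counted
        if current.weekday() < 5 and current not in holidays:
            n -= 1
    return current


def ccpa_deadlines(received: date, extended=False, holidays=frozenset()) -> dict:
    """Hypothetical helper: acknowledgment and substantive response dates."""
    return {
        "acknowledge": add_business_days(received, 10, holidays),
        # 45 calendar days, or 45 + 45 when an extension has been noticed
        "respond": received + timedelta(days=90 if extended else 45),
    }


deadlines = ccpa_deadlines(date(2024, 3, 1))
print(deadlines["acknowledge"], deadlines["respond"])  # 2024-03-15 2024-04-15
```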

### Other Key Regulations to Monitor

| Regulation | Jurisdiction | Key Differentiators |
|---|---|---|
| **LGPD** (Brazil) | Brazil | Similar to GDPR; requires DPO appointment; National Data Protection Authority (ANPD) enforcement |
| **POPIA** (South Africa) | South Africa | Information Regulator oversight; required registration of processing |
| **PIPEDA** (Canada) | Canada (federal) | Consent-based framework; OPC oversight; being modernized |
| **PDPA** (Singapore) | Singapore | Do Not Call registry; mandatory breach notification; PDPC enforcement |
| **Privacy Act** (Australia) | Australia | Australian Privacy Principles (APPs); notifiable data breaches scheme |
| **PIPL** (China) | China | Strict cross-border transfer rules; data localization requirements; CAC oversight |
| **UK GDPR** | United Kingdom | Post-Brexit UK version; ICO oversight; similar to EU GDPR with UK-specific adequacy |

## DPA Review Checklist

When reviewing a Data Processing Agreement or Data Processing Addendum, verify the following:

### Required Elements (GDPR Article 28)

- [ ] **Subject matter and duration**: Clearly defined scope and term of processing
- [ ] **Nature and purpose**: Specific description of what processing will occur and why
- [ ] **Type of personal data**: Categories of personal data being processed
- [ ] **Categories of data subjects**: Whose personal data is being processed
- [ ] **Controller obligations and rights**: Controller's instructions and oversight rights

### Processor Obligations

- [ ] **Process only on documented instructions**: Processor commits to process only per controller's instructions (with exception for legal requirements)
- [ ] **Confidentiality**: Personnel authorized to process have committed to confidentiality
- [ ] **Security measures**: Appropriate technical and organizational measures described (Article 32 reference)
- [ ] **Sub-processor requirements**:
  - [ ] Written authorization requirement (general or specific)
  - [ ] If general authorization: notification of changes with opportunity to object
  - [ ] Sub-processors bound by same obligations via written agreement
  - [ ] Processor remains liable for sub-processor performance
- [ ] **Data subject rights assistance**: Processor will assist controller in responding to data subject requests
- [ ] **Security and breach assistance**: Processor will assist with security obligations, breach notification, DPIAs, and prior consultation
- [ ] **Deletion or return**: On termination, delete or return all personal data (at controller's choice) and delete existing copies unless legal retention required
- [ ] **Audit rights**: Controller has right to conduct audits and inspections (or accept third-party audit reports)
- [ ] **Breach notification**: Processor will notify controller of personal data breaches without undue delay (ideally within 24-48 hours; must enable controller to meet 72-hour regulatory deadline)
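
The sub-processor items in this checklist include one conditional: the right to object only matters under a general authorization. A minimal sketch of that logic, where `subprocessor_gaps` and its parameter names are hypothetical and the inputs come from a reviewer's reading of the clause.

```python
from typing import Optional


def subprocessor_gaps(
    authorization: Optional[str],  # "general", "specific", or None (assumed labels)
    notice_with_objection: bool,
    flow_down: bool,
    processor_liable: bool,
) -> list[str]:
    """Hypothetical helper: list unmet sub-processor checklist items."""
    gaps = []
    if authorization not in ("general", "specific"):
        gaps.append("written authorization")
    # Notice and objection are only checked for general authorization.
    if authorization == "general" and not notice_with_objection:
        gaps.append("notice of changes with opportunity to object")
    if not flow_down:
        gaps.append("same obligations via written agreement")
    if not processor_liable:
        gaps.append("processor liability for sub-processors")
    return gaps


print(subprocessor_gaps("general", False, True, True))
# ['notice of changes with opportunity to object']
```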

### International Transfers

- [ ] **Transfer mechanism identified**: SCCs, adequacy decision, BCRs, or other valid mechanism
- [ ] **SCCs version**: Using current EU SCCs (June 2021 version) if applicable
- [ ] **Correct module**: SCC module matches the exporter and importer roles (C2C, C2P, P2P, or P2C, where C is controller and P is processor)
- [ ] **Transfer impact assessment**: Completed if transferring to countries without adequacy decisions
- [ ] **Supplementary measures**: Technical, organizational, or contractual measures to address gaps identified in transfer impact assessment
- [ ] **UK addendum**: If UK personal data is in scope, UK International Data Transfer Addendum included
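
Several of these items depend on the parties' roles and the destination country. A minimal sketch, assuming SCCs are the chosen mechanism whenever there is no EU adequacy decision (BCRs and other mechanisms are not modeled); `transfer_items` is a hypothetical helper.

```python
# (exporter role, importer role) -> module of the June 2021 EU SCCs
SCC_MODULES = {
    ("controller", "controller"): "Module One (C2C)",
    ("controller", "processor"): "Module Two (C2P)",
    ("processor", "processor"): "Module Three (P2P)",
    ("processor", "controller"): "Module Four (P2C)",
}


def transfer_items(exporter: str, importer: str,
                   eu_adequate: bool, uk_data: bool) -> list[str]:
    """Hypothetical helper: items to look for in the DPA's transfer terms."""
    if eu_adequate:
        items = ["Adequacy decision"]
    else:
        # Assumption: fall back to SCCs rather than BCRs or another mechanism.
        items = [
            f"EU SCCs (June 2021), {SCC_MODULES[(exporter, importer)]}",
            "Transfer impact assessment",
            "Supplementary measures for any gaps found",
        ]
    if uk_data:
        # UK adequacy is decided separately, so always flag it for review.
        items.append("UK transfer mechanism (UK addendum if using EU SCCs)")
    return items


print(transfer_items("controller", "processor", False, False)[0])
# EU SCCs (June 2021), Module Two (C2P)
```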

### Practical Considerations

- [ ] **Liability**: DPA liability provisions align with (or don't conflict with) the main services agreement
- [ ] **Termination alignment**: DPA term aligns with the services agreement
- [ ] **Data locations**: Processing locations specified and acceptable
- [ ] **Security standards**: Specific security standards or certifications required (SOC 2, ISO 27001, etc.)
- [ ] **Insurance**: Adequate insurance coverage for data processing activities

### Common DPA Issues

| Issue | Risk | Standard Position |
|---|---|---|
| Blanket sub-processor authorization without notification | Loss of control over processing chain | Require notification with right to object |
| Breach notification timeline > 72 hours | May prevent timely regulatory notification | Require notification within 24-48 hours |
| No audit rights (or audit rights only via third-party reports) | Cannot verify compliance | Accept SOC 2 Type II + right to audit upon cause |
| Data deletion timeline not specified | Data retained indefinitely | Require deletion within 30-90 days of termination |
| No data processing locations specified | Data could be processed anywhere | Require disclosure of processing locations |
| Outdated SCCs | Invalid transfer mechanism | Require current EU SCCs (2021 version) |
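
The standard positions in this table can serve as a first-pass screen once key terms are extracted from a DPA. A minimal sketch, assuming the upper end of each range (48 hours, 90 days) is the cutoff; `DpaTerms`, its fields, and `flag_issues` are hypothetical.

```python
from dataclasses import dataclass
from typing import Optional


@dataclass
class DpaTerms:
    """Hypothetical summary of terms a reviewer pulled from the DPA."""
    subprocessor_notice: bool
    breach_notice_hours: Optional[int]  # None if unspecified
    audit_on_cause: bool
    deletion_days: Optional[int]        # None if unspecified
    locations: list[str]
    scc_year: Optional[int]             # None if SCCs are not used


def flag_issues(t: DpaTerms) -> list[str]:
    """Return the topics where terms fall short of the standard position."""
    checks = {
        "sub-processors": not t.subprocessor_notice,
        # Assumption: use the upper bound of 24-48 hours and 30-90 days.
        "breach notice": t.breach_notice_hours is None or t.breach_notice_hours > 48,
        "audit": not t.audit_on_cause,
        "deletion": t.deletion_days is None or t.deletion_days > 90,
        "locations": not t.locations,
        "SCCs": t.scc_year is not None and t.scc_year < 2021,
    }
    return [topic for topic, failed in checks.items() if failed]


terms = DpaTerms(True, 72, True, None, ["Ireland"], 2021)
print(flag_issues(terms))  # ['breach notice', 'deletion']
```

Treating an unspecified term as a flag matches the table, where silence on deletion or locations is itself the issue.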

## Data Subject Request Handling

### Request Intake

When a data subject request is received:

1. **Identify the request type**:
   - Access (copy of personal data)
   - Rectification (correction of inaccurate data)
   - Erasure / deletion ("right to be forgotten")
   - Restriction of processing
   - Data portability (structured, machine-readable format)
   - Objection to processing
   - Opt-out of sale/sharing (CCPA/CPRA)
   - Limit use of sensitive personal information (CPRA)

2. **Identify applicable regulation(s)**:
   - Where is the data subject located?
   - Which laws apply based on your organization's presence and activities?
   - What are the specific requirements and timelines?

3. **Verify identity**:
   - Confirm the requester is who they claim to be
   - Use reasonable verification measures proportionate to the sensitivity of the data
   - Do not require excessive documentation

4. **Log the request**:
   - Date received
   - Request type
   - Requester identity
   - Applicable regulation
   - Response deadline
   - Assigned handler
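
The request types from step 1 and the log fields from step 4 map onto a small record. A minimal sketch; the class names, field names, and sample values are hypothetical.

```python
from dataclasses import dataclass
from datetime import date
from enum import Enum


class RequestType(Enum):
    ACCESS = "access"
    RECTIFICATION = "rectification"
    ERASURE = "erasure"
    RESTRICTION = "restriction"
    PORTABILITY = "portability"
    OBJECTION = "objection"
    OPT_OUT = "opt-out of sale/sharing"
    LIMIT_SENSITIVE = "limit use of sensitive PI"


@dataclass(frozen=True)  # Assumption: log entries are not edited after intake
class RequestLogEntry:
    received: date
    request_type: RequestType
    requester_id: str  # Assumption: an internal reference, not raw ID documents
    regulation: str
    deadline: date
    handler: str

    def __post_init__(self):
        if self.deadline < self.received:
            raise ValueError("deadline precedes receipt date")

    def days_left(self, today: date) -> int:
        """Days until the deadline; negative once overdue."""
        return (self.deadline - today).days


entry = RequestLogEntry(date(2024, 3, 1), RequestType.ACCESS, "req-001",
                        "GDPR", date(2024, 3, 31), "privacy-team")
print(entry.days_left(date(2024, 3, 25)))  # 6
```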

### Response Timelines

| Regulation | Initial Acknowledgment | Substantive Response | Extension |
|---|---|---|---|
| GDPR | Not specified (best practice: promptly) | 30 days | +60 days (with notice) |
| CCPA/CPRA | 10 business days | 45 calendar days | +45 days (with notice) |
| UK GDPR | Not specified (best practice: promptly) | 30 days | +60 days (with notice) |
| LGPD | Not specified | 15 days | Limited extensions |
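
GDPR Article 12(3) states its period as one month, extendable by two further months, so a deadline can land earlier than a 30-day count suggests. A minimal sketch of the substantive deadlines, assuming a month ends on the same day number (or the last day of a shorter month). Weekend and holiday roll-forward, CCPA opt-out requests, and LGPD extensions are not modeled; the function names are hypothetical.

```python
import calendar
from datetime import date, timedelta


def add_months(start: date, months: int) -> date:
    """Same day number N months later, clamped to the end of shorter months."""
    index = start.month - 1 + months
    year, month = start.year + index // 12, index % 12 + 1
    return date(year, month, min(start.day, calendar.monthrange(year, month)[1]))


def response_deadline(regulation: str, received: date, extended=False) -> date:
    """Hypothetical helper: substantive response date per regulation."""
    if regulation in ("GDPR", "UK GDPR"):
        return add_months(received, 3 if extended else 1)
    if regulation == "CCPA/CPRA":  # know, delete, and correct requests
        return received + timedelta(days=90 if extended else 45)
    if regulation == "LGPD" and not extended:
        return received + timedelta(days=15)
    raise ValueError("not modeled; check the regulation directly")


# One month from 31 January ends on the last day of February.
print(response_deadline("GDPR", date(2024, 1, 31)))  # 2024-02-29
```

A 30-day count from 31 January 2024 gives 1 March, one day after the calendar-month date.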

### Exemptions and Exceptions

Before fulfilling a request, check whether any exemptions apply:

**Common exemptions across regulations**:
- Establishment, exercise, or defense of legal claims
- Legal obligations requiring retention
- Public interest or official authority
- Freedom of expression and information (for erasure requests)
- Archiving in the public interest or scientific/historical research

**Organization-specific considerations**:
- Litigation hold: Data under a legal hold cannot be deleted while the hold is in place
- Regulatory retention: Financial records, employment records, and other categories may have mandatory retention periods
- Third-party rights: Fulfilling the request might adversely affect the rights of others
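
Exemptions often cover only some of a requester's records, which leads to a partial response. A minimal sketch for an erasure request, assuming each record has already been tagged with hold, retention, and third-party flags; the record keys and `triage_erasure` are hypothetical.

```python
from datetime import date


def triage_erasure(records: list[dict], today: date):
    """Hypothetical helper: split records into (delete, keep-with-reason)."""
    delete, keep = [], {}
    for r in records:
        if r.get("legal_hold"):
            keep[r["id"]] = "litigation hold"
        elif r.get("retain_until") and r["retain_until"] > today:
            keep[r["id"]] = "regulatory retention"
        elif r.get("third_party_impact"):
            # Assumption: route to a reviewer instead of deciding automatically.
            keep[r["id"]] = "third-party rights review"
        else:
            delete.append(r["id"])
    return delete, keep


records = [
    {"id": "newsletter"},
    {"id": "invoice", "retain_until": date(2030, 1, 1)},
    {"id": "dispute-email", "legal_hold": True},
]
to_delete, to_keep = triage_erasure(records, date(2024, 3, 1))
print(to_delete)  # ['newsletter']
```

Storing a reason for each retained record gives the documented basis a partial denial needs.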

### Response Process

1. Gather all of the requester's personal data across systems
2. Apply any exemptions and document the basis
3. Prepare the response: fulfill the request, or explain why all or part of it cannot be fulfilled
4. If denying (in whole or part): cite the specific legal basis for denial
5. Inform the requester of their right to lodge a complaint with the supervisory authority
6. Document the response and retain records of the request and response

## Regulatory Monitoring Basics

### What to Monitor

Maintain awareness of developments in:
- **Regulatory guidance**: New or updated guidance from supervisory authorities (ICO, CNIL, FTC, state AGs, etc.)
- **Enforcement actions**: Fines, orders, and settlements that signal regulatory priorities
- **Legislative changes**: New privacy laws, amendments to existing laws, implementing regulations
- **Industry standards**: Updates to ISO 27001, SOC 2, NIST frameworks, and sector-specific requirements
- **Cross-border transfer developments**: Adequacy decisions, SCC updates, data localization requirements

### Monitoring Approach

1. **Subscribe to regulatory authority communications** (newsletters, RSS feeds, official announcements)
2. **Track relevant legal publications** for analysis of new developments
3. **Review industry association updates** for sector-specific guidance
4. **Maintain a regulatory calendar** of known upcoming deadlines, effective dates, and compliance milestones
5. **Brief the legal team** on material developments that affect the organization's processing activities
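
The regulatory calendar in step 4 can feed the briefing in step 5 by surfacing what falls due soon. A minimal sketch; the `Milestone` type, the 90-day window, and the sample entries are placeholders.

```python
from datetime import date, timedelta
from typing import NamedTuple


class Milestone(NamedTuple):
    name: str
    due: date


def upcoming(entries: list[Milestone], today: date, window_days: int = 90):
    """Hypothetical helper: milestones due within the window, soonest first."""
    horizon = today + timedelta(days=window_days)  # Assumption: 90-day lookahead
    # Past-due entries are excluded here and would need separate tracking.
    return sorted((m for m in entries if today <= m.due <= horizon),
                  key=lambda m: m.due)


milestones = [
    Milestone("example law effective date", date(2025, 3, 15)),
    Milestone("example policy review", date(2025, 2, 1)),
    Milestone("example audit", date(2025, 9, 1)),
]
print([m.name for m in upcoming(milestones, date(2025, 1, 1))])
# ['example policy review', 'example law effective date']
```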

### Escalation Criteria

Escalate regulatory developments to senior counsel or leadership when:
- A new regulation or guidance directly affects the organization's core business activities
- An enforcement action in the organization's sector signals heightened regulatory scrutiny
- A compliance deadline is approaching that requires organizational changes
- A data transfer mechanism the organization relies on is challenged or invalidated
- A regulatory authority initiates an inquiry or investigation involving the organization
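
Read as independent triggers, any one of these criteria is enough to escalate. A minimal sketch under that assumption, using hypothetical tag names that a reviewer would assign to each development.

```python
# Hypothetical tags, one per criterion in the list.
ESCALATION_TRIGGERS = {
    "affects_core_business",
    "sector_enforcement",
    "deadline_needs_org_change",
    "transfer_mechanism_challenged",
    "inquiry_involving_org",
}


def escalation_reasons(tags: set[str]) -> list[str]:
    """Matched triggers, sorted; an empty list means routine monitoring."""
    # Assumption: a single match is sufficient to escalate.
    return sorted(tags & ESCALATION_TRIGGERS)


print(escalation_reasons({"guidance", "transfer_mechanism_challenged"}))
# ['transfer_mechanism_challenged']
```

Returning the matched reasons instead of a yes/no flag tells senior counsel why the item reached them.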

## Tips

1. **Be specific**: "We want to email all our users" is better than "marketing campaign."
2. **Include the geography**: Compliance requirements vary by jurisdiction.
3. **Mention the data**: What personal data is involved? This drives most compliance requirements.
