---
name: legal-response
description: Generate a response to a common legal inquiry using configured templates, with built-in escalation checks for situations that shouldn't use a templated reply. Use when responding to data subject requests, litigation hold notices, vendor legal questions, NDA requests from business teams, or subpoenas.
argument-hint: "[inquiry-type]"
---

# /legal-response -- Generate Response from Templates

> If you see unfamiliar placeholders or need to check which tools are connected, see [CONNECTORS.md](../../CONNECTORS.md).

Generate a response to a common legal inquiry using configured templates. The command customizes the response with matter-specific details and checks for escalation triggers that rule out a templated response.

**Important**: This command assists with legal workflows but does not provide legal advice. Generated responses should be reviewed by qualified legal professionals before being sent, especially for regulated communications.

## Invocation

```
/legal-response [inquiry-type]
```

Common inquiry types:
- `dsr` or `data-subject-request` -- Data subject access/deletion/correction requests
- `hold` or `discovery-hold` -- Litigation hold notices
- `vendor` or `vendor-question` -- Vendor legal questions
- `nda` or `nda-request` -- NDA requests from business teams
- `privacy` or `privacy-inquiry` -- Privacy-related questions
- `subpoena` -- Subpoena or legal process responses
- `insurance` -- Insurance claim notifications
- `custom` -- Use a custom template

If no inquiry type is provided, ask the user what type of response they need and show available categories.

## Workflow

### Step 1: Identify Inquiry Type

Accept the inquiry type from the user. If the type is ambiguous, show available categories and ask for clarification.
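
A minimal sketch of this step, assuming the aliases listed under Invocation. The function name `resolve_inquiry_type` and the prefix-matching rule are hypothetical choices for illustration, not part of the command's definition.

```python
# Aliases copied from the Invocation list, mapped to their short category name.
ALIASES = {
    "dsr": "dsr", "data-subject-request": "dsr",
    "hold": "hold", "discovery-hold": "hold",
    "vendor": "vendor", "vendor-question": "vendor",
    "nda": "nda", "nda-request": "nda",
    "privacy": "privacy", "privacy-inquiry": "privacy",
    "subpoena": "subpoena",
    "insurance": "insurance",
    "custom": "custom",
}


def resolve_inquiry_type(raw: str) -> list[str]:
    """Hypothetical helper: return one category, or several to offer the user."""
    key = raw.strip().lower()
    if key in ALIASES:
        return [ALIASES[key]]
    # Assumption: partial input is matched as a prefix of any alias.
    matches = sorted(
        {category for alias, category in ALIASES.items() if key and alias.startswith(key)}
    )
    # Empty or unrecognized input falls back to showing every category.
    return matches or sorted(set(ALIASES.values()))


print(resolve_inquiry_type("d"))  # ['dsr', 'hold']
```

A result with more than one entry is the signal to ask for clarification instead of guessing.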

### Step 2: Load Template

Look for templates in local settings (e.g., `legal.local.md` or a templates directory).

**If templates are configured:**
- Load the appropriate template for the inquiry type
- Identify required variables (recipient name, dates, specific details)

**If no templates are configured:**
- Inform the user that no templates were found for this inquiry type
- Offer to help create a template (see Template Creation Guide below)
- Provide a reasonable default response structure based on the inquiry type
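
The two branches above can be sketched as follows, assuming templates live in `legal.local.md`, follow the Template Format section of this document, and use the short inquiry type (such as `dsr`) as their **Category** value. `parse_templates` and `load_templates` are hypothetical names.

```python
import re
from pathlib import Path

VARIABLE = re.compile(r"\{\{(\w+)\}\}")


def parse_templates(text: str) -> dict[str, list[dict]]:
    """Hypothetical helper: group templates by category and list their variables."""
    templates: dict[str, list[dict]] = {}
    for section in re.split(r"(?m)^## Template: ", text)[1:]:
        name, _, rest = section.partition("\n")
        # Stop at the next level-2 heading so unrelated settings are not absorbed.
        rest = re.split(r"(?m)^## ", rest)[0]
        category = re.search(r"(?m)^\*\*Category\*\*: (.+)$", rest)
        if category is None:
            continue  # A template without a category cannot be matched to an inquiry.
        # Assumption: the Category value is the short inquiry type, e.g. "dsr".
        templates.setdefault(category.group(1).strip().lower(), []).append({
            "name": name.strip(),
            "text": rest,
            "variables": sorted(set(VARIABLE.findall(rest))),
        })
    return templates


def load_templates(path: str = "legal.local.md") -> dict[str, list[dict]]:
    """Hypothetical helper: an empty result means no templates are configured."""
    settings = Path(path)
    if not settings.is_file():
        return {}
    return parse_templates(settings.read_text(encoding="utf-8"))
```

An empty lookup such as `load_templates().get("dsr", [])` covers both a missing settings file and a missing category, so both lead to the "no templates" branch.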

### Step 3: Check Escalation Triggers

Before generating any response, check the situation against the triggers below. If any trigger applies, do NOT use a templated response.

#### Universal Escalation Triggers (Apply to All Categories)
- The matter involves potential litigation or regulatory investigation
- The inquiry is from a regulator, government agency, or law enforcement
- The response could create a binding legal commitment or waiver
- The matter involves potential criminal liability
- Media attention is involved or likely
- The situation is unprecedented (no prior handling by the team)
- Multiple jurisdictions are involved with conflicting requirements
- The matter involves executive leadership or board members

#### Data Subject Request Escalation Triggers
- Request involves a minor's data, or is from/on behalf of a minor
- Request is from a regulatory authority (not an individual)
- Request involves data that is subject to a litigation hold
- Requester is a current or former employee with an active dispute or HR matter
- Request scope is unusually broad or appears to be a fishing expedition
- Request involves data processed in a jurisdiction with unique requirements
- Request involves special category data (health, biometric, genetic)

#### Discovery Hold Escalation Triggers
- The matter involves potential criminal liability
- The preservation scope is unclear, disputed, or potentially overbroad
- There are questions about whether certain data is within scope
- Prior holds for the same or related matter exist
- The hold may significantly affect ongoing business operations
- The hold conflicts with regulatory deletion requirements
- A custodian objects to the hold scope

#### Vendor Question Escalation Triggers
- The question involves a dispute or potential breach
- The vendor is threatening litigation or termination
- The question involves regulatory compliance (not just contract terms)
- The response could create a binding commitment or waiver
- The response could affect an ongoing negotiation

#### NDA Request Escalation Triggers
- The counterparty is a competitor
- The NDA involves classified government information
- The business context suggests the NDA is for a potential M&A transaction
- The request involves unusual subject matter (AI training data, biometric data, etc.)

#### Subpoena / Legal Process Escalation Triggers
- **ALWAYS requires counsel review** (templates are starting points only)
- Privilege issues are identified
- Third-party data is involved
- Production raises cross-border issues
- The compliance timeline is unreasonable

**When an escalation trigger is detected:**
1. **Stop**: Do not generate a templated response
2. **Alert**: Inform the user that an escalation trigger has been detected
3. **Explain**: Describe which trigger was detected and why it matters
4. **Recommend**: Suggest the appropriate escalation path (senior counsel, outside counsel, specific team member)
5. **Offer**: Provide a draft for counsel review (clearly marked as "DRAFT - FOR COUNSEL REVIEW ONLY") rather than a final response
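
A minimal sketch of this gate, assuming the facts of the matter have already been reduced to short flags. The flag names and both functions are hypothetical, only a subset of the triggers is encoded, and deciding whether a flag applies remains a judgment call.

```python
# Hypothetical flag names; descriptions follow the trigger lists (subset only).
UNIVERSAL = {
    "regulator_inquiry": "Inquiry is from a regulator, government agency, or law enforcement",
    "media_attention": "Media attention is involved or likely",
}
BY_CATEGORY = {
    "dsr": {
        "minor_data": "Request involves a minor's data",
        "data_on_hold": "Request involves data subject to a litigation hold",
    },
    "nda": {"competitor": "The counterparty is a competitor"},
}
ALWAYS_ESCALATE = {"subpoena"}
DRAFT_BANNER = "DRAFT - FOR COUNSEL REVIEW ONLY"


def check_escalation(category: str, flags: set[str]) -> list[str]:
    """Hypothetical helper: return the reasons to escalate (empty if none)."""
    known = {**UNIVERSAL, **BY_CATEGORY.get(category, {})}
    reasons = []
    if category in ALWAYS_ESCALATE:
        reasons.append("This category always requires counsel review")
    for flag in sorted(flags):
        # Assumption: an unrecognized flag escalates instead of being ignored.
        reasons.append(known.get(flag, f"Unrecognized flag: {flag}"))
    return reasons


def label_response(category: str, flags: set[str], body: str) -> str:
    """Hypothetical helper: mark the text as a counsel-only draft when escalated."""
    if check_escalation(category, flags):
        return f"{DRAFT_BANNER}\n\n{body}"
    return body
```

Treating unknown flags as triggers makes the check fail closed, which matches the rule that unprecedented situations escalate.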

### Step 4: Gather Specific Details

Prompt the user for the details needed to customize the response:

**Data Subject Request:**
- Requester name and contact information
- Type of request (access, deletion, correction, portability, opt-out)
- What data is involved
- Applicable regulation (GDPR, CCPA, CPRA, other)
- Response deadline

**Discovery Hold:**
- Matter name and reference number
- Custodians (who needs to preserve)
- Scope of preservation (date range, data types, systems)
- Outside counsel contact
- Effective date

**Vendor Question:**
- Vendor name
- Reference agreement (if applicable)
- Specific question being addressed
- Relevant contract provisions

**NDA Request:**
- Requesting business team and contact
- Counterparty name
- Purpose of the NDA
- Mutual or unilateral
- Any special requirements
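
The checklists above can be sketched as a lookup that reports what still needs to be asked. The field names and `missing_details` are hypothetical, and treating the reference agreement and special requirements as optional is an assumption based on their "if applicable" and "any" wording.

```python
# Hypothetical field names mirroring the checklists. Assumption: the vendor
# reference agreement and NDA special requirements are optional, so omitted.
REQUIRED_DETAILS = {
    "dsr": ["requester_name", "requester_contact", "request_type",
            "data_involved", "regulation", "response_deadline"],
    "hold": ["matter_name", "matter_reference", "custodians",
             "hold_scope", "outside_counsel", "effective_date"],
    "vendor": ["vendor_name", "question", "contract_provisions"],
    "nda": ["business_team", "business_contact", "counterparty",
            "purpose", "mutual_or_unilateral"],
}


def missing_details(category: str, provided: dict[str, str]) -> list[str]:
    """Hypothetical helper: list required fields that are absent or blank."""
    return [
        field
        for field in REQUIRED_DETAILS.get(category, [])
        if not provided.get(field, "").strip()
    ]


print(missing_details("vendor", {"vendor_name": "Example Vendor", "question": " "}))
# ['question', 'contract_provisions']
```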

### Step 5: Generate Response

Populate the template with the gathered details. Ensure the response:
- Uses appropriate tone (professional, clear, not overly legalistic for business audiences)
- Includes all required legal elements for the response type
- References specific dates, deadlines, and obligations
- Provides clear next steps for the recipient
- Includes appropriate disclaimers or caveats

Present the draft response to the user for review before sending.
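
A minimal sketch of populating a template, assuming the `{{variable}}` placeholder syntax used throughout this document. `render` is a hypothetical name and the sample values are invented; the sketch handles substitution only, not tone or legal content.

```python
import re

PLACEHOLDER = re.compile(r"\{\{(\w+)\}\}")


def render(template: str, details: dict[str, str]) -> str:
    """Hypothetical helper: fill every placeholder or refuse to produce a draft."""
    missing = sorted({name for name in PLACEHOLDER.findall(template) if not details.get(name)})
    if missing:
        raise ValueError(f"Missing details: {', '.join(missing)}")
    # A callable replacement inserts values literally, even if they contain backslashes.
    return PLACEHOLDER.sub(lambda match: details[match.group(1)], template)


# Invented sample value.
print(render("Dear {{requester_name}},", {"requester_name": "Jane Doe"}))  # Dear Jane Doe,
```

Raising on a missing value keeps a half-filled draft from reaching the review step with a blank name or deadline.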

#### Customization Guidelines

**Required customization**: Every templated response MUST be customized with:
- Correct names, dates, and reference numbers
- Specific facts of the situation
- Applicable jurisdiction and regulation
- Correct response deadlines based on when the inquiry was received
- Appropriate signature block and contact information

**Tone adjustment**: Adjust tone based on:
- **Audience**: Internal vs. external, business vs. legal, individual vs. regulatory authority
- **Relationship**: New counterparty vs. existing partner vs. adversarial party
- **Sensitivity**: Routine inquiry vs. contentious matter vs. regulatory investigation
- **Urgency**: Standard timeline vs. expedited response needed

**Jurisdiction-specific adjustments:**
- Verify that cited regulations are correct for the requester's jurisdiction
- Adjust timelines to match applicable law
- Include jurisdiction-specific rights information
- Use jurisdiction-appropriate legal terminology
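
As one illustration of adjusting timelines, the sketch below estimates a DSR deadline from the date of receipt. It uses the GDPR Article 12(3) period (one month, extendable by two further months) and the CCPA period for access, deletion, and correction requests (45 days, extendable by another 45). The function names are hypothetical. It assumes the clock starts on the date of receipt and ignores weekends, public holidays, and request types with other deadlines, so confirm the result against the applicable law.

```python
import calendar
from datetime import date, timedelta


def add_months(start: date, months: int) -> date:
    """Hypothetical helper: same day N months later, clamped to the month's end."""
    index = start.month - 1 + months
    year, month = start.year + index // 12, index % 12 + 1
    last_day = calendar.monthrange(year, month)[1]
    return date(year, month, min(start.day, last_day))


def dsr_deadline(regulation: str, received: date, extended: bool = False) -> date:
    """Hypothetical helper. Assumptions: periods run from the date of receipt,
    and no adjustment is made for weekends or public holidays."""
    if regulation == "GDPR":
        return add_months(received, 3 if extended else 1)
    if regulation == "CCPA":
        return received + timedelta(days=90 if extended else 45)
    raise ValueError(f"No deadline rule for {regulation}; confirm with counsel")


print(dsr_deadline("GDPR", date(2025, 1, 31)))  # 2025-02-28
print(dsr_deadline("CCPA", date(2025, 1, 31)))  # 2025-03-17
```

The same receipt date yields different deadlines because one period is counted in calendar months and the other in days.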

### Step 6: Template Creation (If No Template Exists)

If the user wants to create a new template, walk through the Template Creation Guide (see below) and present the finished template for review. Suggest the user save the approved template to their local settings for future use.

## Response Categories

### 1. Data Subject Requests (DSRs)

**Sub-categories**:
- Acknowledgment of receipt
- Identity verification request
- Fulfillment response (access, deletion, correction)
- Partial denial with explanation
- Full denial with explanation
- Extension notification

**Key template elements**:
- Reference to applicable regulation (GDPR, CCPA, etc.)
- Specific timeline for response
- Identity verification requirements
- Rights of the data subject (including right to complain to supervisory authority)
- Contact information for follow-up

**Example template structure**:
```
Subject: Your Data [Access/Deletion/Correction] Request - Reference {{request_id}}

Dear {{requester_name}},

We have received your request dated {{request_date}} to [access/delete/correct] your personal data under [applicable regulation].

[Acknowledgment / verification request / fulfillment details / denial basis]

We will respond substantively by {{response_deadline}}.

[Contact information]
[Rights information]
```
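
This template mixes two kinds of placeholder: `{{variables}}` to substitute and `[bracketed text]` to choose or write by hand. A minimal sketch of a pre-send check that finds either kind left behind; `find_unfilled` is a hypothetical name, and it assumes any bracketed text that is not a Markdown link is unfinished.

```python
import re

# Matches {{variable}} or [bracketed text]; the lookahead skips [text](url) links.
# Assumption: all other bracketed text is an unfinished placeholder.
UNFILLED = re.compile(r"\{\{\w+\}\}|\[[^\[\]\n]+\](?!\()")


def find_unfilled(draft: str) -> list[str]:
    """Hypothetical helper: return leftover placeholders in order of appearance."""
    return UNFILLED.findall(draft)


print(find_unfilled("Under [applicable regulation], by {{response_deadline}}."))
# ['[applicable regulation]', '{{response_deadline}}']
```

Intentional brackets such as `[sic]` are also reported, so treat the result as a list to review, not an automatic rejection.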

### 2. Discovery Holds (Litigation Holds)

**Sub-categories**:
- Initial hold notice to custodians
- Hold reminder / periodic reaffirmation
- Hold modification (scope change)
- Hold release

**Key template elements**:
- Matter name and reference number
- Clear preservation obligations
- Scope of preservation (date range, data types, systems, communication types)
- Prohibition on spoliation (destroying or altering relevant material)
- Contact for questions
- Acknowledgment requirement

**Example template structure**:
```
Subject: LEGAL HOLD NOTICE - {{matter_name}} - Action Required

PRIVILEGED AND CONFIDENTIAL
ATTORNEY-CLIENT COMMUNICATION

Dear {{custodian_name}},

You are receiving this notice because you may possess documents, communications, or data relevant to the matter referenced above.

PRESERVATION OBLIGATION:
Effective immediately, you must preserve all documents and electronically stored information (ESI) related to:
- Subject matter: {{hold_scope}}
- Date range: {{start_date}} to present
- Document types: {{document_types}}

DO NOT delete, destroy, modify, or discard any potentially relevant materials.

[Specific instructions for systems, email, chat, local files]

Please acknowledge receipt of this notice by {{acknowledgment_deadline}}.

Contact {{legal_contact}} with any questions.
```
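
The acknowledgment deadline in this notice needs follow-up tracking. A minimal sketch of finding custodians who need a reminder, assuming acknowledgments are recorded as a date (or `None` while outstanding) and the deadline day itself still counts as on time; `overdue_acknowledgments` and the custodian names are hypothetical.

```python
from datetime import date
from typing import Optional


def overdue_acknowledgments(
    acknowledged: dict[str, Optional[date]], deadline: date, today: date
) -> list[str]:
    """Hypothetical helper: custodians with no acknowledgment after the deadline."""
    # Assumption: acknowledging on the deadline day is on time.
    if today <= deadline:
        return []
    return sorted(name for name, when in acknowledged.items() if when is None)


# Invented sample data.
status = {"Custodian A": date(2025, 3, 3), "Custodian B": None}
print(overdue_acknowledgments(status, date(2025, 3, 7), date(2025, 3, 10)))  # ['Custodian B']
```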

### 3. Privacy Inquiries

**Sub-categories**:
- Cookie/tracking inquiry responses
- Privacy policy questions
- Data sharing practice inquiries
- Children's data inquiries
- Cross-border transfer questions

**Key template elements**:
- Reference to the organization's privacy notice
- Specific answers based on current practices
- Links to relevant privacy documentation
- Contact information for the privacy team

### 4. Vendor Legal Questions

**Sub-categories**:
- Contract status inquiry response
- Amendment request response
- Compliance certification request response
- Audit request response
- Insurance certificate request response

**Key template elements**:
- Reference to the applicable agreement
- Specific response to the vendor's question
- Any required caveats or limitations
- Next steps and timeline

### 5. NDA Requests

**Sub-categories**:
- Sending the organization's standard form NDA
- Accepting a counterparty's NDA (with markup)
- Declining an NDA request with explanation
- NDA renewal or extension

**Key template elements**:
- Purpose of the NDA
- Standard terms summary
- Execution instructions
- Timeline expectations

### 6. Subpoena / Legal Process

**Sub-categories**:
- Acknowledgment of receipt
- Objection letter
- Request for extension
- Compliance cover letter

**Key template elements**:
- Case reference and jurisdiction
- Specific objections (if any)
- Preservation confirmation
- Timeline for compliance
- Privilege log reference (if applicable)

**Critical note**: Subpoena responses almost always require individualized counsel review. Templates serve as starting frameworks, not final responses.

### 7. Insurance Notifications

**Sub-categories**:
- Initial claim notification
- Supplemental information
- Reservation of rights response

**Key template elements**:
- Policy number and coverage period
- Description of the matter or incident
- Timeline of events
- Requested coverage confirmation

## Template Management Methodology

### Template Organization

Templates should be organized by category and maintained in the team's local settings. Each template should include:

1. **Category**: The type of inquiry the template addresses
2. **Template name**: A descriptive identifier
3. **Use case**: When this template is appropriate
4. **Escalation triggers**: When this template should NOT be used
5. **Required variables**: Information that must be customized for each use
6. **Template body**: The response text with variable placeholders
7. **Follow-up actions**: Standard steps after sending the response
8. **Last reviewed date**: When the template was last verified for accuracy
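
The eight fields above can be sketched as a single record. The class name, field names, and the 365-day review interval are assumptions for illustration; this document does not prescribe a review interval.

```python
from dataclasses import dataclass
from datetime import date


@dataclass
class Template:
    """Hypothetical record with one attribute per required field."""
    category: str
    name: str
    use_case: str
    escalation_triggers: list[str]
    required_variables: list[str]
    body: str
    follow_up_actions: list[str]
    last_reviewed: date

    def needs_review(self, today: date, max_age_days: int = 365) -> bool:
        # Assumption: 365 days is a placeholder interval; use the team's own policy.
        return (today - self.last_reviewed).days > max_age_days
```

Storing the last reviewed date as a date, not free text, makes it possible to warn the user before a stale template is used.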

### Template Lifecycle

1. **Creation**: Draft the template based on best practices and team input
2. **Review**: Have the legal team review and approve the template content
3. **Publication**: Add the template to the library with its metadata
4. **Use**: Generate responses using the template
5. **Feedback**: Track when templates are modified during use to identify improvement opportunities
6. **Update**: Revise templates when laws, policies, or best practices change
7. **Retirement**: Archive templates that are no longer applicable
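
The lifecycle above can be sketched as a small state machine. The stage names come from the list; the transition table and `advance` are hypothetical, including the assumptions that an updated template returns to review before republication and that retirement is final.

```python
from enum import Enum


class Stage(Enum):
    CREATION = "creation"
    REVIEW = "review"
    PUBLICATION = "publication"
    USE = "use"
    FEEDBACK = "feedback"
    UPDATE = "update"
    RETIREMENT = "retirement"


# Assumed transitions: updates re-enter review, and retirement is terminal.
TRANSITIONS = {
    Stage.CREATION: {Stage.REVIEW},
    Stage.REVIEW: {Stage.PUBLICATION, Stage.CREATION},
    Stage.PUBLICATION: {Stage.USE},
    Stage.USE: {Stage.FEEDBACK, Stage.UPDATE, Stage.RETIREMENT},
    Stage.FEEDBACK: {Stage.USE, Stage.UPDATE},
    Stage.UPDATE: {Stage.REVIEW},
    Stage.RETIREMENT: set(),
}


def advance(current: Stage, target: Stage) -> Stage:
    """Hypothetical helper: move to the target stage only if the move is allowed."""
    if target not in TRANSITIONS[current]:
        raise ValueError(f"Cannot move from {current.value} to {target.value}")
    return target
```

Under these assumptions, no path reaches publication without passing through review.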

## Template Creation Guide

When helping users create new templates:

### 1. Define the Use Case
- What type of inquiry does this address?
- How frequently does this come up?
- Who is the typical audience?
- What is the typical urgency level?

### 2. Identify Required Elements
- What information must be included in every response?
- What regulatory requirements apply?
- What organizational policies govern this type of response?

### 3. Define Variables
- What changes with each use? (names, dates, specifics)
- What stays the same? (legal requirements, standard language)
- Use clear variable names: `{{requester_name}}`, `{{response_deadline}}`, `{{matter_reference}}`

### 4. Draft the Template
- Write in clear, professional language
- Avoid unnecessary legal jargon for business audiences
- Include all legally required elements
- Add placeholders for all variable content
- Include a subject line template if for email use

### 5. Define Escalation Triggers
- What situations should NOT use this template?
- What characteristics indicate the matter needs individualized attention?
- Be specific: vague triggers are not useful

### 6. Add Metadata
- Template name and category
- Version number and last reviewed date
- Author and approver
- Follow-up actions checklist

### Template Format

```markdown
## Template: {{template_name}}
**Category**: {{category}}
**Version**: {{version}} | **Last Reviewed**: {{date}}
**Approved By**: {{approver}}

### Use When
- [Condition 1]
- [Condition 2]

### Do NOT Use When (Escalation Triggers)
- [Trigger 1]
- [Trigger 2]

### Variables
| Variable | Description | Example |
|---|---|---|
| {{var1}} | [what it is] | [example value] |
| {{var2}} | [what it is] | [example value] |

### Subject Line
[Subject template with {{variables}}]

### Body
[Response body with {{variables}}]

### Follow-Up Actions
1. [Action 1]
2. [Action 2]

### Notes
[Any special instructions for users of this template]
```
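
Because this format declares variables in one section and uses them in two others, the lists can drift apart. A minimal sketch of a consistency check, assuming the headings shown in the format and no extra `###` headings inside the body; `split_sections` and `check_variables` are hypothetical names.

```python
import re

PLACEHOLDER = re.compile(r"\{\{(\w+)\}\}")
TABLE_ROW = re.compile(r"(?m)^\|\s*\{\{(\w+)\}\}\s*\|")


def split_sections(template: str) -> dict[str, str]:
    """Hypothetical helper: map each level-3 heading to the text under it."""
    # Assumption: the response body contains no level-3 headings of its own.
    parts = re.split(r"(?m)^### (.+)$", template)
    return {heading.strip(): text for heading, text in zip(parts[1::2], parts[2::2])}


def check_variables(template: str) -> dict[str, list[str]]:
    """Hypothetical helper: compare declared variables with the ones in use."""
    sections = split_sections(template)
    declared = set(TABLE_ROW.findall(sections.get("Variables", "")))
    content = sections.get("Subject Line", "") + sections.get("Body", "")
    used = set(PLACEHOLDER.findall(content))
    return {"undeclared": sorted(used - declared), "unused": sorted(declared - used)}
```

An `undeclared` variable is the more serious finding, since it has no description or example to guide the person filling it in.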

## Output Format

```
## Generated Response: [Inquiry Type]

**To**: [recipient]
**Subject**: [subject line]

---

[Response body]

---

### Escalation Check
[Confirmation that no escalation triggers were detected, OR flagged triggers with recommendations]

### Follow-Up Actions
1. [Post-send actions]
2. [Calendar reminders to set]
3. [Tracking or logging requirements]
```
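
A minimal sketch of assembling this layout. `format_output`, its parameters, and the "No escalation triggers detected." wording are assumptions; the draft banner text comes from Step 3.

```python
DRAFT_BANNER = "DRAFT - FOR COUNSEL REVIEW ONLY"


def format_output(
    inquiry_type: str,
    recipient: str,
    subject: str,
    body: str,
    triggers: dict[str, str],
    actions: list[str],
) -> str:
    """Hypothetical helper: `triggers` maps each trigger to its recommendation."""
    if triggers:
        check = "\n".join(f"- {name}: {advice}" for name, advice in triggers.items())
        body = f"{DRAFT_BANNER}\n\n{body}"  # Flagged matters get a counsel-only draft.
    else:
        check = "No escalation triggers detected."  # Assumed wording.
    steps = "\n".join(f"{number}. {action}" for number, action in enumerate(actions, 1))
    return "\n\n".join([
        f"## Generated Response: {inquiry_type}",
        f"**To**: {recipient}\n**Subject**: {subject}",
        "---",
        body,
        "---",
        f"### Escalation Check\n{check}",
        f"### Follow-Up Actions\n{steps}",
    ])
```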

## Notes

- Always present the draft response for user review before suggesting it be sent
- If connected to email via MCP, offer to create a draft email with the response
- Track response deadlines and offer to set calendar reminders
- For regulated responses (DSRs, subpoenas), always note the applicable deadline and regulatory requirements
- Treat templates as living documents: when the user modifies a templated response, suggest a matching update to the template
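
One way to spot template updates worth suggesting is to compare the generated draft with the version the user approved. A minimal sketch using a line-level diff; `user_edits` is a hypothetical name and the sample text is invented.

```python
import difflib


def user_edits(generated: str, approved: str) -> list[str]:
    """Hypothetical helper: return removed ("- ") and added ("+ ") lines only."""
    diff = difflib.ndiff(generated.splitlines(), approved.splitlines())
    # Unchanged lines ("  ") and ndiff's intraline hint lines ("? ") are dropped.
    return [line for line in diff if line.startswith(("- ", "+ "))]


# Invented sample text.
print(user_edits("Dear Jane,\nWe will reply soon.", "Dear Jane,\nWe will reply by 1 March."))
# ['- We will reply soon.', '+ We will reply by 1 March.']
```

An edit that recurs across several responses is a stronger candidate for a template change than a one-off, matter-specific edit.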
