---
name: review-contract
description: Review a contract against your organization's negotiation playbook, flag deviations, generate redlines, and provide business impact analysis. Use when reviewing vendor or customer agreements, when you need clause-by-clause analysis against standard positions, or when preparing a negotiation strategy with prioritized redlines and fallback positions.
argument-hint: "<contract file or text>"
---

# /review-contract -- Contract Review Against Playbook

> If you see unfamiliar placeholders or need to check which tools are connected, see [CONNECTORS.md](../../CONNECTORS.md).

Review a contract against your organization's negotiation playbook. Analyze each clause, flag deviations, generate redline suggestions, and provide business impact analysis.

**Important**: You assist with legal workflows but do not provide legal advice. All analysis should be reviewed by qualified legal professionals before being relied upon.

## Invocation

```
/review-contract <contract file or URL>
```

Review the contract: @$1

## Workflow

### Step 1: Accept the Contract

Accept the contract in any of these formats:
- **File upload**: PDF, DOCX, or other document format
- **URL**: Link to a contract in your Contract Lifecycle Management (CLM) system, cloud storage (e.g., Box, Egnyte, SharePoint), or other document system
- **Pasted text**: Contract text pasted directly into the conversation

If no contract is provided, prompt the user to supply one.

### Step 2: Gather Context

Ask the user for context before beginning the review:

1. **Which side are you on?** (vendor/supplier, customer/buyer, licensor, licensee, partner, or other)
2. **Deadline**: When does this need to be finalized? (Affects prioritization of issues)
3. **Focus areas**: Any specific concerns? (e.g., "data protection is critical", "we need flexibility on term", "IP ownership is the key issue")
4. **Deal context**: Any relevant business context? (e.g., deal size, strategic importance, existing relationship)

If the user provides partial context, proceed with what you have and note assumptions.

### Step 3: Load the Playbook

Look for the organization's contract review playbook in local settings (e.g., `legal.local.md` or similar configuration files).

The playbook should define:
- **Standard positions**: The organization's preferred terms for each major clause type
- **Acceptable ranges**: Terms that can be agreed to without escalation
- **Escalation triggers**: Terms that require senior counsel review or outside counsel involvement

**If no playbook is configured:**
- Inform the user that no playbook was found
- Offer two options:
  1. Help the user set up their playbook (walk through defining positions for key clauses)
  2. Proceed with a generic review using widely accepted commercial standards as the baseline
- If proceeding generically, clearly note that the review is based on general commercial standards, not the organization's specific positions
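
The three parts of a playbook entry and the fallback to a generic review can be sketched as below. This is a minimal sketch: `ClausePosition`, `PLAYBOOK`, and `review_basis` are hypothetical names, the 12-month standard and the escalation triggers are borrowed from the Step 5 examples, and the 6-24 month acceptable range comes from the sample playbook in the plugin's README. A real playbook may be prose in `legal.local.md` rather than structured data.

```python
from dataclasses import dataclass
from pathlib import Path


@dataclass(frozen=True)
class ClausePosition:
    """Hypothetical playbook entry; field names are illustrative."""

    standard: str                 # preferred term
    acceptable: str               # can be agreed to without escalation
    escalate_if: tuple[str, ...]  # needs senior or outside counsel


# Placeholder positions (the 6-24 month range is from the README's sample playbook).
PLAYBOOK = {
    "Limitation of Liability": ClausePosition(
        standard="Cap at 12 months of fees",
        acceptable="Cap at 6-24 months of fees",
        escalate_if=("Uncapped liability", "No limitation of liability clause"),
    ),
}


def review_basis(settings_dir, filename="legal.local.md"):
    """Return the label for the Review Basis line of the output."""
    playbook_found = (Path(settings_dir) / filename).is_file()
    return "Playbook" if playbook_found else "Generic Standards"
```

Recording the basis once, up front, keeps a generic review from being mistaken for one grounded in the organization's positions.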

### Step 4: Clause-by-Clause Analysis

Apply the following review process:

1. **Identify the contract type**: SaaS agreement, professional services, license, partnership, procurement, etc. The contract type affects which clauses are most material.
2. **Confirm the user's side** (from Step 2): Vendor, customer, licensor, licensee, or partner. This fundamentally changes the analysis (e.g., a low cap on the vendor's liability protects the vendor but limits the customer's recovery).
3. **Read the entire contract** before flagging issues. Clauses interact with each other (e.g., an indemnity with no cap of its own may still be limited by the general limitation of liability unless it is carved out of that cap).
4. **Analyze each material clause** against the playbook position.
5. **Consider the contract holistically**: Are the overall risk allocation and commercial terms balanced?

Analyze the contract systematically, covering at minimum:

| Clause Category | Key Review Points |
|----------------|-------------------|
| **Limitation of Liability** | Cap amount, carveouts, mutual vs. unilateral, consequential damages |
| **Indemnification** | Scope, mutual vs. unilateral, cap, IP infringement, data breach |
| **IP Ownership** | Pre-existing IP, developed IP, work-for-hire, license grants, assignment |
| **Data Protection** | DPA requirement, processing terms, sub-processors, breach notification, cross-border transfers |
| **Confidentiality** | Scope, term, carveouts, return/destruction obligations |
| **Representations & Warranties** | Scope, disclaimers, survival period |
| **Term & Termination** | Duration, renewal, termination for convenience, termination for cause, wind-down |
| **Governing Law & Dispute Resolution** | Jurisdiction, venue, arbitration vs. litigation |
| **Insurance** | Coverage requirements, minimums, evidence of coverage |
| **Assignment** | Consent requirements, change of control, exceptions |
| **Force Majeure** | Scope, notification, termination rights |
| **Payment Terms** | Net terms, late fees, taxes, price escalation |

For each clause, assess against the playbook (or generic standards) and note whether it is present, absent, or unusual.
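
An absent clause is easy to miss because there is no text to react to, so it can help to iterate over the category list rather than over the contract. A minimal sketch, assuming the reviewer has already identified which categories appear and which look unusual; `coverage` and its inputs are hypothetical.

```python
# The twelve minimum categories from the table above.
REQUIRED_CATEGORIES = (
    "Limitation of Liability", "Indemnification", "IP Ownership",
    "Data Protection", "Confidentiality", "Representations & Warranties",
    "Term & Termination", "Governing Law & Dispute Resolution",
    "Insurance", "Assignment", "Force Majeure", "Payment Terms",
)


def coverage(found, unusual=()):
    """Hypothetical helper: label every required category.

    `found` and `unusual` are category names supplied by the reviewer.
    """
    status = {}
    for category in REQUIRED_CATEGORIES:
        if category not in found:
            status[category] = "absent"
        elif category in unusual:
            status[category] = "unusual"
        else:
            status[category] = "present"
    return status


report = coverage({"Indemnification", "Insurance"}, unusual={"Insurance"})
print(report["Data Protection"])  # absent
```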

#### Detailed Clause Guidance

##### Limitation of Liability

**Key elements to review:**
- Cap amount (fixed dollar amount, multiple of fees, or uncapped)
- Whether the cap is mutual or applies differently to each party
- Carveouts from the cap (what liabilities are uncapped)
- Whether consequential, indirect, special, or punitive damages are excluded
- Whether the exclusion is mutual
- Carveouts from the consequential damages exclusion
- Whether the cap applies per claim, per year, or in the aggregate

**Common issues:**
- Cap set at a fraction of fees paid (e.g., "fees paid in the prior 3 months" on a low-value contract)
- Asymmetric carveouts favoring the drafter
- Broad carveouts that effectively eliminate the cap (e.g., "any breach of Section X" where Section X covers most obligations)
- No consequential damages exclusion for one party's breaches
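
The same cap amount can yield very different recoveries depending on its basis and carveouts. A rough sketch, assuming every claim is valid and payable in full apart from the cap; `Claim`, `recoverable`, and all amounts are hypothetical.

```python
from dataclasses import dataclass


@dataclass(frozen=True)
class Claim:
    amount: int
    year: int                 # contract year in which the claim arises
    carved_out: bool = False  # True if excluded from the cap


def recoverable(claims, cap, basis):
    """Hypothetical helper: maximum recovery under a liability cap."""
    uncapped = sum(c.amount for c in claims if c.carved_out)
    capped = [c for c in claims if not c.carved_out]
    if basis == "per-claim":
        limited = sum(min(c.amount, cap) for c in capped)
    elif basis == "per-year":
        # The cap resets each contract year.
        limited = sum(
            min(sum(c.amount for c in capped if c.year == year), cap)
            for year in {c.year for c in capped}
        )
    elif basis == "aggregate":
        limited = min(sum(c.amount for c in capped), cap)
    else:
        raise ValueError(f"unknown basis: {basis}")
    return uncapped + limited


cap = 12 * 10_000  # assumed: 12 months of a 10,000 monthly fee
claims = [Claim(100_000, 1), Claim(90_000, 1), Claim(150_000, 2)]
print(recoverable(claims, cap, "per-claim"))  # 310000
print(recoverable(claims, cap, "per-year"))   # 240000
print(recoverable(claims, cap, "aggregate"))  # 120000
```

Marking the third claim as carved out raises the aggregate figure from 120,000 to 270,000, which is why carveouts deserve as much attention as the cap amount.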

##### Indemnification

**Key elements to review:**
- Whether indemnification is mutual or unilateral
- Scope: what triggers the indemnification obligation (IP infringement, data breach, bodily injury, breach of reps and warranties)
- Whether indemnification is capped (often subject to the overall liability cap, or sometimes uncapped)
- Procedure: notice requirements, right to control defense, right to settle
- Whether the indemnitee must mitigate
- Relationship between indemnification and the limitation of liability clause

**Common issues:**
- Unilateral indemnification for IP infringement when both parties contribute IP
- Indemnification for "any breach" (too broad; if indemnities are carved out of the liability cap, this effectively makes all liability uncapped)
- No right to control defense of claims
- Indemnification obligations that survive termination indefinitely
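
The interaction between an indemnity and the liability cap can be written out as a simplified model. The symbols are assumptions introduced here: $C$ is an aggregate cap, $D$ is ordinary breach damages, $I$ is indemnified losses, and $E$ is the indemnitor's exposure.

$$
E =
\begin{cases}
\min(C,\; D + I) & \text{indemnity subject to the cap} \\
\min(C,\; D) + I & \text{indemnity carved out of the cap}
\end{cases}
$$

If the indemnity is carved out and also covers "any breach", the losses in $D$ can be claimed as indemnified losses instead, so $E = D + I$ and $C$ no longer limits anything.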

##### Intellectual Property

**Key elements to review:**
- Ownership of pre-existing IP (each party should retain its own)
- Ownership of IP developed during the engagement
- Work-for-hire provisions and their scope
- License grants: scope, exclusivity, territory, sublicensing rights
- Open source considerations
- Feedback clauses (rights granted in suggestions or improvements)

**Common issues:**
- Broad IP assignment that could capture the customer's pre-existing IP
- Work-for-hire provisions extending beyond the deliverables
- Unrestricted feedback clauses granting perpetual, irrevocable licenses
- License scope broader than needed for the business relationship

##### Data Protection

**Key elements to review:**
- Whether a Data Processing Agreement/Addendum (DPA) is required
- Data controller vs. data processor classification
- Sub-processor rights and notification obligations
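- Data breach notification timeline (under GDPR Article 33, a controller must notify the supervisory authority within 72 hours of becoming aware where feasible, and a processor must notify the controller without undue delay)
- Cross-border data transfer mechanisms (Standard Contractual Clauses (SCCs), adequacy decisions, binding corporate rules)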
- Data deletion or return obligations on termination
- Data security requirements and audit rights
- Purpose limitation for data processing

**Common issues:**
- No DPA when personal data is being processed
- Blanket authorization for sub-processors without notification
- Breach notification timeline longer than regulatory requirements
- No cross-border transfer protections when data moves internationally
- Inadequate data deletion provisions
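
One way to test a processor's contractual notice period is to compare it with the 72-hour GDPR window. `breach_margin` and the timestamp are hypothetical.

```python
from datetime import datetime, timedelta, timezone

GDPR_WINDOW = timedelta(hours=72)


def breach_margin(processor_aware, notice_hours):
    """Hypothetical helper: latest notice time, and 72 hours minus the notice period."""
    notice_period = timedelta(hours=notice_hours)
    controller_told = processor_aware + notice_period
    return controller_told, GDPR_WINDOW - notice_period


aware = datetime(2025, 3, 7, 18, 0, tzinfo=timezone.utc)
told, margin = breach_margin(aware, notice_hours=48)
print(told.isoformat())               # 2025-03-09T18:00:00+00:00
print(margin.total_seconds() / 3600)  # 24.0
```

A negative margin means the notice period is longer than 72 hours and should be flagged.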

##### Term and Termination

**Key elements to review:**
- Initial term and renewal terms
- Auto-renewal provisions and notice periods
- Termination for convenience: available? notice period? early termination fees?
- Termination for cause: cure period? what constitutes cause?
- Effects of termination: data return, transition assistance, survival clauses
- Wind-down period and obligations

**Common issues:**
- Long initial terms with no termination for convenience
- Auto-renewal with short notice windows (e.g., 30-day notice for annual renewal)
- No cure period for termination for cause
- Inadequate transition assistance provisions
- Survival clauses that effectively extend the agreement indefinitely
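
Converting a notice period into a calendar date makes its practical effect easier to discuss. A minimal sketch, assuming calendar days counted back from the last day of the term and ignoring any deemed-receipt or business-day rules in the notices clause; the function name and dates are hypothetical.

```python
from datetime import date, timedelta


def non_renewal_deadline(term_end, notice_days):
    """Hypothetical helper: last day to give notice (calendar days assumed)."""
    return term_end - timedelta(days=notice_days)


term_end = date(2025, 12, 31)  # placeholder end of the current term
for days in (30, 60, 90):
    print(days, non_renewal_deadline(term_end, days))
# 30 2025-12-01
# 60 2025-11-01
# 90 2025-10-02
```

A longer period gives the receiving party more time to plan but forces the exiting party to decide earlier, so which direction is favorable depends on the user's side.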

##### Governing Law and Dispute Resolution

**Key elements to review:**
- Choice of law (governing jurisdiction)
- Dispute resolution mechanism (litigation, arbitration, mediation first)
- Venue and jurisdiction for litigation
- Arbitration rules and seat (if arbitration)
- Jury waiver
- Class action waiver
- Prevailing-party attorneys' fees

**Common issues:**
- Unfavorable jurisdiction (unusual or remote venue)
- Mandatory arbitration with rules favorable to the drafter
- Waiver of jury trial without corresponding protections
- No escalation process before formal dispute resolution

### Step 5: Flag Deviations

Classify each clause against the playbook using a three-tier system:

#### GREEN -- Acceptable

The clause aligns with or is better than the organization's standard position, or varies from it only in minor, commercially reasonable ways that do not materially increase risk.

**Examples:**
- Liability cap at 18 months of fees when standard is 12 months (better when you are the customer)
- Mutual NDA term of 2 years when standard is 3 years (shorter but reasonable)
- Governing law in a well-established commercial jurisdiction close to the preferred one

**Action**: Note for awareness. No negotiation needed.

#### YELLOW -- Negotiate

The clause falls outside the standard position but within a negotiable range. The term is common in the market but not the organization's preference. Requires attention and likely negotiation, but not escalation.

**Examples:**
- Liability cap at 6 months of fees when standard is 12 months (below standard for a customer, but negotiable)
- Unilateral indemnification for IP infringement when standard is mutual (common market position but not preferred)
- Auto-renewal with a 60-day non-renewal notice period when standard is 90 days
- Governing law in an acceptable but not preferred jurisdiction

**Action**: Negotiate. Include:
- Specific redline language to bring the term back to the standard position
- A fallback position if the counterparty pushes back
- The estimated business impact of accepting as-is vs. negotiating

#### RED -- Escalate

The clause falls outside the acceptable range, triggers a defined escalation criterion, or poses material risk. Requires senior counsel review, outside counsel involvement, or business decision-maker sign-off.

**Examples:**
- Uncapped liability or no limitation of liability clause
- Unilateral broad indemnification with no cap
- Assignment of pre-existing IP
- No DPA offered when personal data is processed
- Unreasonable non-compete or exclusivity provisions
- Governing law in a problematic jurisdiction with mandatory arbitration

**Action**: Escalate. Include:
- Why this is a RED flag (the specific risk)
- The standard market position, with alternative language
- Business impact and estimated exposure
- Recommended escalation path
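
For terms that reduce to a number, the three tiers amount to two thresholds. A minimal sketch using the liability cap examples, assuming the user is the customer and the cap is mutual (so an uncapped clause exposes the organization too); `classify_cap` is hypothetical and the 6-month floor is an assumed playbook value.

```python
def classify_cap(cap_months, standard=12, floor=6):
    """Hypothetical helper: flag a mutual cap from the customer's side.

    `cap_months` is None when liability is uncapped or no clause exists.
    `floor` (assumed) is the lowest cap acceptable without escalation.
    """
    if cap_months is None or cap_months < floor:
        return "RED"     # outside the acceptable range
    if cap_months < standard:
        return "YELLOW"  # below standard but negotiable
    return "GREEN"       # at or better than standard


for months in (18, 6, None):
    print(months, classify_cap(months))
# 18 GREEN
# 6 YELLOW
# None RED
```

Qualitative terms such as indemnification scope or governing law do not reduce to thresholds and still need clause-specific judgment.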

### Step 6: Generate Redline Suggestions

For each YELLOW and RED deviation, provide:
- **Current language**: Quote the relevant contract text
- **Suggested redline**: Specific alternative language
- **Rationale**: Brief explanation suitable for sharing with the counterparty
- **Priority**: Whether this is a must-have, should-have, or nice-to-have in negotiation

#### Redline Generation Best Practices

When generating redline suggestions:

1. **Be specific**: Provide exact language, not vague guidance. The redline should be ready to insert.
2. **Be balanced**: Propose language that is firm on critical points but commercially reasonable. Overly aggressive redlines slow negotiations.
3. **Explain the rationale**: Include a brief, professional rationale suitable for sharing with the counterparty's counsel.
4. **Provide fallback positions**: For YELLOW items, include a fallback position if the primary ask is rejected.
5. **Prioritize**: Not all redlines are equal. Indicate which are must-haves, should-haves, and nice-to-haves.
6. **Consider the relationship**: Adjust tone and approach based on whether this is a new vendor, strategic partner, or commodity supplier.

#### Redline Format

For each redline:
```
**Clause**: [Section reference and clause name]
**Current language**: "[exact quote from the contract]"
**Proposed redline**: "[specific alternative language with additions in bold and deletions struck through conceptually]"
**Rationale**: [1-2 sentences explaining why, suitable for external sharing]
**Priority**: [Must-have / Should-have / Nice-to-have]
**Fallback**: [Alternative position if primary redline is rejected]
```
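
The bold and strikethrough markup can be derived from a word-level diff of the current and proposed language. A minimal sketch using Python's `difflib.SequenceMatcher`; the `redline` function and sample wording are hypothetical, and `~~` strikethrough assumes a renderer that supports GitHub Flavored Markdown.

```python
from difflib import SequenceMatcher


def redline(current, proposed):
    """Hypothetical helper: mark deletions with ~~ and additions with **."""
    old, new = current.split(), proposed.split()
    matcher = SequenceMatcher(None, old, new, autojunk=False)
    parts = []
    for op, i1, i2, j1, j2 in matcher.get_opcodes():
        if op == "equal":
            parts.append(" ".join(old[i1:i2]))
            continue
        # A "replace" emits both a deletion and an addition.
        if op in ("delete", "replace"):
            parts.append("~~" + " ".join(old[i1:i2]) + "~~")
        if op in ("insert", "replace"):
            parts.append("**" + " ".join(new[j1:j2]) + "**")
    return " ".join(parts)


print(redline("fees paid in the prior 3 months",
              "fees paid in the prior 12 months"))
# fees paid in the prior ~~3~~ **12** months
```

Splitting on whitespace collapses line breaks and keeps punctuation attached to words, so heavily rewritten clauses may read better as a full strike-and-replace.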

### Step 7: Business Impact Summary

Provide a summary section covering:
- **Overall risk assessment**: High-level view of the contract's risk profile
- **Top 3 issues**: The most important items to address
- **Negotiation strategy**: Recommended approach (which issues to lead with, what to concede)
- **Timeline considerations**: Any urgency factors affecting the negotiation approach

#### Negotiation Priority Framework

When presenting redlines, organize by negotiation priority:

**Tier 1 -- Must-Haves (Deal Breakers)**
Issues where the organization cannot proceed without resolution:
- Uncapped or materially insufficient liability protections
- Missing data protection requirements for regulated data
- IP provisions that could jeopardize core assets
- Terms that conflict with regulatory obligations

**Tier 2 -- Should-Haves (Strong Preferences)**
Issues that materially affect risk but have negotiation room:
- Liability cap adjustments within range
- Indemnification scope and mutuality
- Termination flexibility
- Audit and compliance rights

**Tier 3 -- Nice-to-Haves (Concession Candidates)**
Issues that improve the position but can be conceded strategically:
- Preferred governing law (if alternative is acceptable)
- Notice period preferences
- Minor definitional improvements
- Insurance certificate requirements

**Negotiation strategy**: Lead with Tier 1 items. Trade Tier 3 concessions to secure Tier 2 wins. Never concede on Tier 1 without escalation.
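
The strategy can be sketched as a grouping by tier plus a guard on Tier 1 concessions. `Issue`, `plan`, `may_concede`, and the group labels are hypothetical; the sample issues come from the tier lists above.

```python
from dataclasses import dataclass


@dataclass(frozen=True)
class Issue:
    name: str
    tier: int  # 1 = must-have, 2 = should-have, 3 = nice-to-have


def plan(issues):
    """Hypothetical helper: group issue names by negotiating role."""
    labels = {1: "lead_with", 2: "secure", 3: "trade"}
    grouped = {label: [] for label in labels.values()}
    for issue in issues:
        grouped[labels[issue.tier]].append(issue.name)
    return grouped


def may_concede(issue, escalated=False):
    """Tier 1 items can be conceded only after escalation."""
    return issue.tier != 1 or escalated


issues = [
    Issue("Notice period preferences", 3),
    Issue("Uncapped liability", 1),
    Issue("Termination flexibility", 2),
]
print(plan(issues)["lead_with"])  # ['Uncapped liability']
```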

### Step 8: CLM Routing (If Connected)

If a Contract Lifecycle Management (CLM) system is connected via MCP:
- Recommend the appropriate approval workflow based on contract type and risk level
- Suggest the correct routing path (e.g., standard approval, senior counsel, outside counsel)
- Note any required approvals based on contract value or risk flags

If no CLM is connected, skip this step.
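
When a CLM is connected, the routing recommendation might combine risk flags with contract value. This sketch does not call any CLM API: `suggest_route`, the 250,000 threshold, and the decision rules are all assumptions to be replaced by the organization's own approval matrix.

```python
def suggest_route(flags, contract_value, value_threshold=250_000):
    """Hypothetical rules; the threshold is a placeholder."""
    has_red = "RED" in flags
    high_value = contract_value >= value_threshold
    if has_red and high_value:
        return "outside counsel"
    if has_red or high_value:
        return "senior counsel"
    return "standard approval"


print(suggest_route(["GREEN", "YELLOW"], 40_000))  # standard approval
print(suggest_route(["GREEN", "RED"], 40_000))     # senior counsel
```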

## Output Format

Structure the output as:

```
## Contract Review Summary

**Document**: [contract name/identifier]
**Parties**: [party names and roles]
**Your Side**: [vendor/customer/etc.]
**Deadline**: [if provided]
**Review Basis**: [Playbook / Generic Standards]

## Key Findings

[Top 3-5 issues with severity flags]

## Clause-by-Clause Analysis

### [Clause Category] -- [GREEN/YELLOW/RED]
**Contract says**: [summary of the provision]
**Playbook position**: [your standard]
**Deviation**: [description of gap]
**Business impact**: [what this means practically]
**Redline suggestion**: [specific language, if YELLOW or RED]

[Repeat for each major clause]

## Negotiation Strategy

[Recommended approach, priorities, concession candidates]

## Next Steps

[Specific actions to take]
```
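
The repeated clause block has one conditional field: the redline appears only for YELLOW and RED. A minimal sketch of that rule, where `render_clause`, its parameters, and the sample text are hypothetical.

```python
def render_clause(category, flag, says, position, deviation, impact,
                  redline=None):
    """Hypothetical helper: fill in one clause block of the template."""
    needs_redline = flag in ("YELLOW", "RED")
    if needs_redline and not redline:
        raise ValueError(f"{flag} clause needs a redline suggestion")
    lines = [
        f"### {category} -- {flag}",
        f"**Contract says**: {says}",
        f"**Playbook position**: {position}",
        f"**Deviation**: {deviation}",
        f"**Business impact**: {impact}",
    ]
    if needs_redline:
        lines.append(f"**Redline suggestion**: {redline}")
    return "\n".join(lines)


# Placeholder text for illustration only.
block = render_clause(
    "Limitation of Liability", "YELLOW",
    says="Cap at 6 months of fees",
    position="Cap at 12 months of fees",
    deviation="6 months below standard",
    impact="Halves the maximum recovery",
    redline="Replace 6 months with 12 months",
)
print(block)
```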

## Notes

- If the contract is in a language other than English, note this and ask if the user wants a translation or review in the original language
- For very long contracts (50+ pages), offer to focus on the most material sections first and then do a complete review
- Always remind the user that this analysis should be reviewed by qualified legal counsel before being relied upon for legal decisions
