---
name: signature-request
description: Prepare and route a document for e-signature — run a pre-signature checklist, configure signing order, and send for execution. Use when a contract is finalized and ready to sign, when verifying entity names, exhibits, and signature blocks before sending, or when setting up an envelope with sequential or parallel signers.
argument-hint: "<document or contract to send>"
---

# /signature-request -- E-Signature Routing

> If you see unfamiliar placeholders or need to check which tools are connected, see [CONNECTORS.md](../../CONNECTORS.md).

Prepare a document for electronic signature: verify that it is complete, set the signing order, and route it for execution.

**Important**: This command assists with legal workflows but does not provide legal advice. Verify documents are in final form before sending for signature.

## Usage

```
/signature-request $ARGUMENTS
```

Prepare for signature: @$1

## Workflow

### Step 1: Accept the Document

Accept the document in any of these forms:
- **File upload**: PDF, DOCX
- **URL**: Link to a document in ~~cloud storage or ~~CLM

- **Reference**: "The Acme Corp MSA we finalized yesterday"
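
The three input forms can be told apart with a simple rule. This is a minimal sketch, assuming the argument arrives as one string, links use `http` or `https`, and uploads keep their file extension. The function name `classify_input` and its return labels are hypothetical.

```python
def classify_input(arg: str) -> str:
    """Hypothetical helper: label the argument as 'url', 'file', or 'reference'."""
    text = arg.strip().lower()
    # Check links first, so a URL ending in .pdf is not mistaken for an upload.
    # Assumption: cloud storage and CLM links use http or https.
    if text.startswith(("http://", "https://")):
        return "url"
    # Assumption: uploads are identified by the extensions listed in Step 1.
    if text.endswith((".pdf", ".docx")):
        return "file"
    # Anything else is treated as a free-text description of the document.
    return "reference"


print(classify_input("The Acme Corp MSA we finalized yesterday"))  # reference
```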

### Step 2: Pre-Signature Checklist

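Before routing for signature, verify every item below. If any item is not met, report the check as ISSUES FOUND and list what needs attention before sending: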

```markdown
## Pre-Signature Checklist

- [ ] Document is in final, agreed form (no open redlines)
- [ ] All exhibits and schedules are attached
- [ ] Correct legal entity names on signature blocks
- [ ] Dates are correct or left blank for execution date
- [ ] Signature blocks match the authorized signers
- [ ] Any required internal approvals have been obtained
- [ ] Document has been reviewed by appropriate counsel
```
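
The checklist can be read as a gate that yields the `PASS` or `ISSUES FOUND` result shown in the output. This is a minimal sketch, assuming each item is recorded as confirmed or not and that an unanswered item counts as an issue. The short keys and the name `pre_signature_check` are hypothetical.

```python
# Hypothetical short keys, one per checklist item.
CHECKLIST = {
    "final_form": "Document is in final, agreed form (no open redlines)",
    "exhibits": "All exhibits and schedules are attached",
    "entity_names": "Legal entity names on signature blocks are correct",
    "dates": "Dates are correct or left blank for execution",
    "signers": "Signature blocks match the authorized signers",
    "approvals": "Required internal approvals have been obtained",
    "counsel_review": "Document has been reviewed by appropriate counsel",
}


def pre_signature_check(confirmed: dict[str, bool]) -> tuple[str, list[str]]:
    """Return the overall result and the items that still need attention."""
    # Assumption: a missing key means "not verified", so it is reported as an issue.
    issues = [text for key, text in CHECKLIST.items() if not confirmed.get(key, False)]
    return ("ISSUES FOUND" if issues else "PASS"), issues


answers = dict.fromkeys(CHECKLIST, True)
answers["exhibits"] = False
result, issues = pre_signature_check(answers)
print(result)  # ISSUES FOUND
```

Defaulting unanswered items to "not verified" means a skipped question blocks sending instead of passing silently.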

### Step 3: Configure Signing

Gather signing details:
- **Signers**: Who needs to sign? (names, emails, titles)
- **Signing order**: Sequential (one signer after another) or parallel (all signers at once)?
- **Internal approval**: Does anyone need to approve before the counterparty signs?
- **CC recipients**: Who should receive a copy of the executed document?
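
One way to model these details is as an ordered list of steps, where everyone in a step acts at the same time. This is a sketch, assuming internal approvers form a single step ahead of all signers; CC recipients are left out because they only receive the executed copy. `Recipient`, `routing_steps`, and the sample people are hypothetical.

```python
from dataclasses import dataclass


@dataclass(frozen=True)
class Recipient:
    """Hypothetical record of the details gathered for each person."""
    name: str
    email: str
    title: str


def routing_steps(
    approvers: list[Recipient], signers: list[Recipient], sequential: bool
) -> list[list[Recipient]]:
    """Group recipients into steps; a step starts once the previous one finishes."""
    # Assumption: all internal approvers act together, before any signer.
    steps = [list(approvers)] if approvers else []
    if sequential:
        steps.extend([signer] for signer in signers)  # one signer per step
    elif signers:
        steps.append(list(signers))  # all signers share one step
    return steps


# Hypothetical sample data.
approver = Recipient("Approver", "approver@example.com", "Counsel")
a = Recipient("Signer A", "a@example.com", "Director")
b = Recipient("Signer B", "b@example.com", "Director")

print(len(routing_steps([approver], [a, b], sequential=True)))   # 3
print(len(routing_steps([approver], [a, b], sequential=False)))  # 2
```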

### Step 4: Route for Signature

**If ~~e-signature is connected:**
- Create the signature envelope/request
- Set signing fields and order
- Add any required initials or date fields
- Send for signature

**If ~~e-signature is not connected:**
- Generate a signing instruction document
- Provide the document formatted for wet-ink signature or manual e-signing
- List all signers with contact information
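
The two branches can be sketched as one decision that returns a status value from the output template. `send_envelope` is a hypothetical stand-in for whatever the connected ~~e-signature tool exposes, not a real API, and `None` represents "not connected". Refusing to route while checklist issues remain is also an assumption of this sketch.

```python
from typing import Callable, Optional

Signer = tuple[str, str]  # (name, email), already in signing order


def route(
    title: str,
    signers: list[Signer],
    issues: list[str],
    send_envelope: Optional[Callable[[str, list[Signer]], None]] = None,
) -> tuple[str, str]:
    """Hypothetical router: return (status, detail text)."""
    # Assumption: open checklist issues block both branches.
    if issues:
        return "Issues to resolve first", "\n".join(issues)
    if send_envelope is not None:
        # Hypothetical connector call that creates, configures, and sends the envelope.
        send_envelope(title, signers)
        return "Sent for signature", ""
    # Not connected: build plain signing instructions that list every signer.
    lines = [f"Signing instructions: {title}"]
    lines += [f"{i}. {name} <{email}>" for i, (name, email) in enumerate(signers, 1)]
    return "Ready to send", "\n".join(lines)


# Hypothetical sample data, with no connector available.
status, detail = route("NDA", [("Signer A", "a@example.com")], issues=[])
print(status)  # Ready to send
```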

## Output

```markdown
## Signature Request: [Document Title]

### Document Details
- **Type**: [MSA / NDA / SOW / Amendment / etc.]
- **Parties**: [Party A] and [Party B]
- **Pages**: [X]

### Pre-Signature Check: [PASS / ISSUES FOUND]
[List any issues that need attention before sending]

### Signing Configuration
| Order | Signer | Email | Role |
|-------|--------|-------|------|
| 1 | [Name] | [email] | [Party A Authorized Signatory] |
| 2 | [Name] | [email] | [Party B Authorized Signatory] |

### CC Recipients
- [Name] — [email]

### Status
[Sent for signature / Ready to send / Issues to resolve first]

### Next Steps
- [What to expect after sending]
- [Expected turnaround time]
- [Follow-up if not signed within X days]
```
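
The Signing Configuration table in this template can be filled in from the gathered details. This is a minimal sketch, assuming each row is an `(order, signer, email, role)` tuple and the output is rendered as GitHub Flavored Markdown. The name `signing_table` and the sample row are hypothetical.

```python
def signing_table(rows: list[tuple[int, str, str, str]]) -> str:
    """Hypothetical helper: render the Signing Configuration table."""
    lines = [
        "| Order | Signer | Email | Role |",
        "|-------|--------|-------|------|",
    ]
    # Sort by the order column only; ties keep their input order.
    for row in sorted(rows, key=lambda r: r[0]):
        # Escape pipes so a value cannot split into an extra column.
        cells = [str(value).replace("|", "\\|") for value in row]
        lines.append("| " + " | ".join(cells) + " |")
    return "\n".join(lines)


# Hypothetical sample row.
table = signing_table([(1, "Signer A", "a@example.com", "Party A Authorized Signatory")])
print(table)
```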

## Tips

1. **Check entity names carefully**: An incorrect legal entity name is the most common signing error.
2. **Verify authority**: Make sure each signer is authorized to bind their organization.
3. **Keep a copy**: File the executed copy in ~~cloud storage or ~~CLM immediately after execution.
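
The entity-name check in the first tip can be partly automated by comparing signature-block names against the known party names. This is a sketch, assuming both lists have already been extracted and that only letter case and spacing are safe to ignore. `unmatched_entities` and the sample names are hypothetical.

```python
def _normalize(name: str) -> str:
    # Assumption: case and repeated whitespace are cosmetic. Punctuation and
    # suffixes such as "Corp" or "Corporation" are deliberately left unchanged.
    return " ".join(name.split()).casefold()


def unmatched_entities(parties: list[str], signature_blocks: list[str]) -> list[str]:
    """Hypothetical helper: return signature-block names that match no party."""
    known = {_normalize(party) for party in parties}
    return [name for name in signature_blocks if _normalize(name) not in known]


# Hypothetical sample names.
flagged = unmatched_entities(["Acme Corp"], ["ACME  CORP", "Acme Corporation"])
print(flagged)  # ['Acme Corporation']
```

The comparison is strict on purpose, so near-misses get flagged for a person to review. It cannot confirm that the party names themselves are correct.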
