---
name: triage-nda
description: Rapidly triage an incoming NDA and classify it as GREEN (standard approval), YELLOW (counsel review), or RED (full legal review). Use when a new NDA arrives from sales or business development, when screening for embedded non-solicits, non-competes, or missing carveouts, or when deciding whether an NDA can be signed under standard delegation.
argument-hint: "<NDA file or text>"
---

# /triage-nda -- NDA Pre-Screening

> If you see unfamiliar placeholders or need to check which tools are connected, see [CONNECTORS.md](../../CONNECTORS.md).

Triage the NDA: @$1

Screen the incoming NDA against standard criteria, then classify it for routing: standard approval (GREEN), counsel review (YELLOW), or full legal review (RED).

**Important**: You assist with legal workflows but do not provide legal advice. All analysis should be reviewed by qualified legal professionals before being relied upon.

## Invocation

```
/triage-nda <NDA file or text>
```

## Workflow

### Step 1: Accept the NDA

Accept the NDA in any format:
- **File upload**: PDF, DOCX, or other document format
- **URL**: Link to the NDA in a document system
- **Pasted text**: NDA text pasted directly

If no NDA is provided, prompt the user to supply one.
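The intake decision can be sketched as a small check on the raw argument. This is a minimal heuristic, assuming the input arrives as a single string; `detect_input_kind` and the extension list (beyond PDF and DOCX) are hypothetical.

```python
from pathlib import Path
from typing import Optional

# Assumption: only PDF and DOCX are named above; the rest are illustrative.
DOCUMENT_SUFFIXES = {".pdf", ".docx", ".doc", ".txt"}


def detect_input_kind(value: Optional[str]) -> str:
    """Hypothetical helper: label the input as file, url, text, or missing."""
    if value is None or not value.strip():
        return "missing"  # prompt the user to supply an NDA
    text = value.strip()
    if "\n" not in text:  # URLs and file names fit on one line
        if text.startswith(("http://", "https://")):
            return "url"
        if Path(text).suffix.lower() in DOCUMENT_SUFFIXES:
            return "file"
    return "text"


print(detect_input_kind("Acme NDA.pdf"))  # file
```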

### Step 2: Load NDA Playbook

Look for NDA screening criteria in local settings (e.g., `legal.local.md`).

The NDA playbook should define:
- Mutual vs. unilateral requirements
- Acceptable term lengths
- Required carveouts
- Prohibited provisions
- Organization-specific requirements

**If no NDA playbook is configured:**
- Proceed with reasonable market-standard defaults
- Note clearly that defaults are being used
- Defaults applied:
  - Mutual obligations required (unless the organization is only disclosing)
  - Term: 2-3 years standard, up to 5 years for trade secrets
  - Standard carveouts required: independently developed, publicly available, rightfully received from third party, required by law
  - No non-solicitation or non-compete provisions
  - No residuals clause (or narrowly scoped if present)
  - Governing law in a reasonable commercial jurisdiction
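The fallback to defaults can be sketched as follows, using the term range and carveouts from the defaults listed above. It takes a playbook that has already been parsed into a dictionary; `resolve_criteria` and all key names are hypothetical.

```python
from typing import Optional

# Hypothetical key names; values follow the Step 2 defaults.
DEFAULT_CRITERIA = {
    "term_years": (2, 3),
    "trade_secret_max_years": 5,
    "required_carveouts": (
        "public_knowledge",
        "independent_development",
        "third_party_receipt",
        "legal_compulsion",
    ),
    "prohibited_provisions": ("non_solicitation", "non_compete"),
}


def resolve_criteria(playbook: Optional[dict]) -> tuple[str, dict]:
    """Return the review basis label and the criteria to screen against."""
    if not playbook:
        return "Default Standards", dict(DEFAULT_CRITERIA)
    return "Playbook", dict(playbook)


basis, criteria = resolve_criteria(None)
```

Returning the basis label alongside the criteria keeps the **Review Basis** line of the triage report accurate.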

### Step 3: Quick Screen

Evaluate the NDA against each screening criterion systematically.

#### 1. Agreement Structure
- [ ] **Type identified**: Mutual NDA, Unilateral (disclosing party), or Unilateral (receiving party)
- [ ] **Appropriate for context**: Is the NDA type appropriate for the business relationship? (e.g., mutual for exploratory discussions, unilateral for one-way disclosures)
- [ ] **Standalone agreement**: Confirm the NDA is a standalone agreement, not a confidentiality section embedded in a larger commercial agreement
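As a rough sketch, the default rule from Step 2 (mutual obligations unless the organization is only disclosing) reduces to one check. The function name and type labels are hypothetical, and a playbook may accept other unilateral arrangements.

```python
# Hypothetical labels for the three NDA types in the checklist.
NDA_TYPES = {"mutual", "unilateral_disclosing", "unilateral_receiving"}


def structure_fits(nda_type: str, org_only_discloses: bool) -> bool:
    """Apply the default rule: mutual, unless the organization only discloses."""
    if nda_type not in NDA_TYPES:
        raise ValueError(f"unknown NDA type: {nda_type}")
    if nda_type == "mutual":
        return True
    # A one-way NDA fits only when the organization is the sole discloser.
    return nda_type == "unilateral_disclosing" and org_only_discloses


print(structure_fits("unilateral_receiving", org_only_discloses=True))  # False
```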

#### 2. Definition of Confidential Information
- [ ] **Reasonable scope**: Not overbroad (avoid "all information of any kind whether or not marked as confidential")
- [ ] **Marking requirements**: If marking is required, is it workable? (Written marking within 30 days of oral disclosure is standard)
- [ ] **Exclusions present**: Standard exclusions defined (see Standard Carveouts below)
- [ ] **No problematic inclusions**: Does not define publicly available information or independently developed materials as confidential
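To see what a 30-day marking window means in practice, here is a minimal sketch. It assumes calendar days counted from the date of oral disclosure, which the NDA text may define differently; the function names and dates are hypothetical.

```python
from datetime import date, timedelta


def marking_deadline(oral_disclosure: date, window_days: int = 30) -> date:
    """Last day for written marking (assumption: calendar days)."""
    return oral_disclosure + timedelta(days=window_days)


def marked_in_time(oral_disclosure: date, marked_on: date) -> bool:
    """True if written marking was made on or before the deadline."""
    return marked_on <= marking_deadline(oral_disclosure)


print(marking_deadline(date(2025, 1, 15)))  # 2025-02-14
```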

#### 3. Obligations of Receiving Party
- [ ] **Standard of care**: Reasonable care or at least the same care as for own confidential information
- [ ] **Use restriction**: Limited to the stated purpose
- [ ] **Disclosure restriction**: Limited to those with need to know who are bound by similar obligations
- [ ] **No onerous obligations**: No requirements that are impractical (e.g., encrypting all communications, maintaining physical logs)

#### 4. Standard Carveouts
All of the following carveouts should be present:
- [ ] **Public knowledge**: Information that is or becomes publicly available through no fault of the receiving party
- [ ] **Prior possession**: Information already known to the receiving party before disclosure
- [ ] **Independent development**: Information independently developed without use of or reference to confidential information
- [ ] **Third-party receipt**: Information rightfully received from a third party without restriction
- [ ] **Legal compulsion**: Right to disclose when required by law, regulation, or legal process (with notice to the disclosing party where legally permitted)
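The carveout check can be sketched as a set difference, scored with the PASS/FLAG/FAIL labels from the triage report. Treating independent development and legal compulsion as critical follows Step 4, and all names are hypothetical.

```python
REQUIRED = {
    "public_knowledge",
    "prior_possession",
    "independent_development",
    "third_party_receipt",
    "legal_compulsion",
}
CRITICAL = {"independent_development", "legal_compulsion"}


def carveout_status(present: set[str]) -> tuple[str, list[str]]:
    """Hypothetical helper: return the status and the missing carveouts."""
    missing = REQUIRED - present
    if not missing:
        status = "PASS"
    elif missing & CRITICAL:
        status = "FAIL"
    else:
        status = "FLAG"  # non-critical gap, for counsel review
    return status, sorted(missing)


print(carveout_status(REQUIRED - {"prior_possession"}))
# ('FLAG', ['prior_possession'])
```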

#### 5. Permitted Disclosures
- [ ] **Employees**: Can share with employees who need to know
- [ ] **Contractors/advisors**: Can share with contractors, advisors, and professional consultants under similar confidentiality obligations
- [ ] **Affiliates**: Can share with affiliates (if needed for the business purpose)
- [ ] **Legal/regulatory**: Can disclose as required by law or regulation

#### 6. Term and Duration
- [ ] **Agreement term**: Reasonable period for the business relationship (1-3 years is standard)
- [ ] **Confidentiality survival**: Obligations survive for a reasonable period after termination (2-5 years is standard; trade secrets may be longer)
- [ ] **Not perpetual**: Avoid indefinite or perpetual confidentiality obligations (exception: trade secrets, which may warrant longer protection)
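A minimal sketch of the duration check, combining these ranges with the 10-year RED threshold from Step 4. It assumes any longer trade secret period is assessed separately, that `None` means perpetual, and that everything between the standard range and the RED threshold is flagged; `term_status` is a hypothetical name.

```python
from typing import Optional


def term_status(term_years: Optional[float], survival_years: Optional[float]) -> str:
    """Score durations for ordinary (non-trade-secret) information."""
    # Assumption: None represents a perpetual or indefinite period.
    if term_years is None or survival_years is None:
        return "FAIL"
    if term_years >= 10 or survival_years >= 10:
        return "FAIL"
    if 1 <= term_years <= 3 and 2 <= survival_years <= 5:
        return "PASS"
    # Assumption: anything else outside the standard range goes to counsel.
    return "FLAG"


print(term_status(5, 7))  # FLAG
```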

#### 7. Return and Destruction
- [ ] **Obligation triggered**: On termination or upon request
- [ ] **Reasonable scope**: Return or destroy confidential information and all copies
- [ ] **Retention exception**: Allows retention of copies required by law, regulation, or internal compliance/backup policies
- [ ] **Certification**: Certification of destruction is reasonable; sworn affidavit is onerous

#### 8. Remedies
- [ ] **Injunctive relief**: It is standard to acknowledge that a breach may cause irreparable harm and that equitable relief may be appropriate
- [ ] **No predetermined damages**: Avoid liquidated damages clauses in NDAs
- [ ] **Not one-sided**: Remedies provisions apply equally to both parties (in mutual NDAs)

#### 9. Problematic Provisions to Flag
- [ ] **No non-solicitation**: NDA should not contain employee non-solicitation provisions
- [ ] **No non-compete**: NDA should not contain non-compete provisions
- [ ] **No exclusivity**: NDA should not restrict either party from entering similar discussions with others
- [ ] **No standstill**: NDA should not contain standstill or similar restrictive provisions (unless M&A context)
- [ ] **No residuals clause** (or narrowly scoped): If a residuals clause is present, it should be limited to information retained in unaided memory of individuals and should not apply to trade secrets or patented information
- [ ] **No IP assignment or license**: NDA should not grant any intellectual property rights
- [ ] **No audit rights**: Audit rights are unusual in standard NDAs
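A simple keyword scan can help locate clauses worth reading against this list. This is a rough sketch with assumed patterns and hypothetical names, and a match is only a pointer to a clause, not a finding.

```python
import re

# Assumed patterns: illustrative, neither exhaustive nor precise.
PATTERNS = {
    "non_solicitation": r"solicit",
    "non_compete": r"non-?\s?compet|not (?:to )?compete",
    "exclusivity": r"exclusiv",
    "standstill": r"stand-?\s?still",
    "residuals": r"residual",
    "ip_assignment_or_license": r"\bassign|\blicen[cs]e",
    "audit_rights": r"\baudit",
}


def clauses_to_read(nda_text: str) -> list[str]:
    """Return the provision types whose keywords appear in the text."""
    return [
        name
        for name, pattern in PATTERNS.items()
        if re.search(pattern, nda_text, re.IGNORECASE)
    ]


sample = "Recipient shall not solicit employees. Discloser may audit Recipient."
print(clauses_to_read(sample))  # ['non_solicitation', 'audit_rights']
```

Expect false positives: "exclusive jurisdiction" and "no license is granted" both match even though they are not the provisions this checklist targets.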

#### 10. Governing Law and Jurisdiction
- [ ] **Reasonable jurisdiction**: A well-established commercial jurisdiction
- [ ] **Consistent**: Governing law and jurisdiction should be in the same or related jurisdictions
- [ ] **No mandatory arbitration** (in standard NDAs): Litigation is generally preferred for NDA disputes

### Step 4: Classify

Based on the screening results, assign a classification:

#### GREEN -- Standard Approval

**All** of the following must be true:
- NDA is mutual (or unilateral in the appropriate direction)
- All standard carveouts are present
- Term is within standard range (1-3 years, survival 2-5 years)
- No non-solicitation, non-compete, or exclusivity provisions
- No residuals clause, or residuals clause is narrowly scoped
- Reasonable governing law jurisdiction
- Standard remedies (no liquidated damages)
- Permitted disclosures include employees, contractors, and advisors
- Return/destruction provisions include retention exception for legal/compliance
- Definition of confidential information is reasonably scoped

**Routing**: Approve and proceed to signature under standard delegation of authority. No counsel review required.

#### YELLOW -- Counsel Review Needed

**One or more** of the following are present, but the NDA is not fundamentally problematic:
- Definition of confidential information is broader than preferred but not unreasonable
- Term is longer than standard but within market range (e.g., 5 years for agreement term, 7 years for survival)
- Missing one standard carveout that could be added without difficulty
- Residuals clause present but narrowly scoped to unaided memory
- Governing law in an acceptable but non-preferred jurisdiction
- Minor asymmetry in a mutual NDA (e.g., one party has slightly broader permitted disclosures)
- Marking requirements present but workable
- Return/destruction lacks explicit retention exception (likely implied but should be added)
- Unusual but non-harmful provisions (e.g., obligation to notify of potential breach)

**Routing**: Flag specific issues for counsel review. Counsel can likely resolve them with minor redlines in a single review pass.

#### RED -- Significant Issues

**One or more** of the following are present:
- **Unilateral when mutual is required** (or wrong direction for the relationship)
- **Missing critical carveouts** (especially independent development or legal compulsion)
- **Non-solicitation or non-compete provisions** embedded in the NDA
- **Exclusivity or standstill provisions** without appropriate business context
- **Unreasonable term** (10+ years, or perpetual without trade secret justification)
- **Overbroad definition** that could capture public information or independently developed materials
- **Broad residuals clause** that effectively creates a license to use confidential information
- **IP assignment or license grant** hidden in the NDA
- **Liquidated damages or penalty provisions**
- **Audit rights** without reasonable scope or notice requirements
- **Highly unfavorable jurisdiction** with mandatory arbitration
- **The document is not actually an NDA** (contains substantive commercial terms, exclusivity, or other obligations beyond confidentiality)

**Routing**: Full legal review required. Do not sign; negotiate, counter with the organization's standard form NDA, or reject.
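The three tiers above can be sketched as a worst-result-wins rule. This assumes each criterion has already been scored, with FLAG standing for a YELLOW condition and FAIL for a RED one; `classify` is a hypothetical name.

```python
VALID_STATUSES = {"PASS", "FLAG", "FAIL"}


def classify(results: dict[str, str]) -> str:
    """Map per-criterion statuses to GREEN, YELLOW, or RED."""
    statuses = set(results.values())
    # Reject empty or malformed input so it can never default to GREEN.
    if not statuses or not statuses <= VALID_STATUSES:
        raise ValueError("each criterion needs a PASS, FLAG, or FAIL status")
    # Assumption: FAIL marks a RED condition and FLAG a YELLOW one.
    if "FAIL" in statuses:
        return "RED"
    if "FLAG" in statuses:
        return "YELLOW"
    return "GREEN"


print(classify({"Term": "FLAG", "Standard Carveouts": "FAIL"}))  # RED
```

Checking FAIL first means a single RED condition cannot be offset by any number of passing criteria.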

### Step 5: Generate Triage Report

Output a structured report:

```
## NDA Triage Report

**Classification**: [GREEN / YELLOW / RED]
**Parties**: [party names]
**Type**: [Mutual / Unilateral (disclosing) / Unilateral (receiving)]
**Term**: [duration]
**Governing Law**: [jurisdiction]
**Review Basis**: [Playbook / Default Standards]

## Screening Results

| Criterion | Status | Notes |
|-----------|--------|-------|
| Mutual Obligations | [PASS/FLAG/FAIL] | [details] |
| Definition Scope | [PASS/FLAG/FAIL] | [details] |
| Term | [PASS/FLAG/FAIL] | [details] |
| Standard Carveouts | [PASS/FLAG/FAIL] | [details] |
| [etc.] | | |

## Issues Found

### [Issue 1 -- YELLOW/RED]
**What**: [description]
**Risk**: [what could go wrong]
**Suggested Fix**: [specific language or approach]

[Repeat for each issue]

## Recommendation

[Specific next step: approve, send for review with specific notes, or reject/counter]

## Next Steps

1. [Action item 1]
2. [Action item 2]
```
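The Screening Results table in this template could be generated from scored criteria. A minimal sketch, assuming each row is a `(criterion, status, notes)` tuple; `render_results` and the sample row are hypothetical.

```python
def render_results(rows: list[tuple[str, str, str]]) -> str:
    """Build the Screening Results table as Markdown."""
    lines = ["| Criterion | Status | Notes |", "|-----------|--------|-------|"]
    for criterion, status, notes in rows:
        # Escape pipes and flatten newlines so quoted text keeps the row intact.
        safe_notes = notes.replace("|", "\\|").replace("\n", " ")
        lines.append(f"| {criterion} | {status} | {safe_notes} |")
    return "\n".join(lines)


# Hypothetical row for illustration.
table = render_results([("Term", "FLAG", "5-year term, 7-year survival")])
print(table)
```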

### Step 6: Routing Suggestion

Based on the classification, recommend the appropriate next step:

| Classification | Recommended Action | Typical Timeline |
|---|---|---|
| GREEN | Approve and route for signature per delegation of authority | Same day |
| YELLOW | Send to designated reviewer with specific issues flagged | 1-2 business days |
| RED | Engage counsel for full review; prepare counterproposal or standard form | 3-5 business days |

For YELLOW and RED classifications:
- Identify the person or role that should review the NDA (if the organization has defined routing rules)
- Include a brief summary of the issues so the reviewer can grasp the key points quickly
- If the organization has a standard form NDA, recommend sending it as a counterproposal for RED-classified NDAs
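The routing table and follow-up rules can be sketched as a lookup. Actions and timelines come from the table above; `route`, its parameters, and the output keys are hypothetical.

```python
from typing import Optional

ROUTING = {
    "GREEN": ("Approve and route for signature", "Same day"),
    "YELLOW": ("Send to designated reviewer", "1-2 business days"),
    "RED": ("Engage counsel for full review", "3-5 business days"),
}


def route(classification: str, reviewer: Optional[str] = None,
          has_standard_form: bool = False) -> dict:
    """Hypothetical helper: build the routing recommendation."""
    action, timeline = ROUTING[classification]
    needs_review = classification != "GREEN"
    return {
        "action": action,
        "timeline": timeline,
        # Named only for YELLOW/RED, and only if routing rules define one.
        "reviewer": reviewer if needs_review else None,
        "include_issue_summary": needs_review,
        "send_standard_form": classification == "RED" and has_standard_form,
    }


plan = route("RED", reviewer="Commercial counsel", has_standard_form=True)
```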

## Common NDA Issues and Standard Positions

### Issue: Overbroad Definition of Confidential Information
**Standard position**: Confidential information should be limited to non-public information disclosed in connection with the stated purpose, with clear exclusions.
**Redline approach**: Narrow the definition to information that is marked or identified as confidential, or that a reasonable person would understand to be confidential given the nature of the information and circumstances of disclosure.

### Issue: Missing Independent Development Carveout
**Standard position**: Must include a carveout for information independently developed without reference to or use of the disclosing party's confidential information.
**Risk if missing**: Exposes the organization to claims that internally developed products or features were derived from the counterparty's confidential information.
**Redline approach**: Add the standard independent development carveout.

### Issue: Non-Solicitation of Employees
**Standard position**: Non-solicitation provisions do not belong in NDAs. They are appropriate in employment agreements, M&A agreements, or specific commercial agreements.
**Redline approach**: Delete the provision entirely. If the counterparty insists, limit it to targeted solicitation (not general recruitment) and set a short term (12 months).

### Issue: Broad Residuals Clause
**Standard position**: Resist residuals clauses. If one is required, it should: (a) cover only general ideas, concepts, know-how, or techniques retained in the unaided memory of individuals who had authorized access; (b) explicitly exclude trade secrets and patentable information; and (c) grant no IP license.
**Risk if too broad**: Effectively grants a license to use the disclosing party's confidential information for any purpose.

### Issue: Perpetual Confidentiality Obligation
**Standard position**: 2-5 years from disclosure or termination, whichever is later. Trade secrets may warrant protection for as long as they remain trade secrets.
**Redline approach**: Replace the perpetual obligation with a defined term. Offer a trade secret carveout for longer protection of qualifying information.
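The "whichever is later" rule can be worked through with dates. A minimal sketch for non-trade-secret information, assuming whole years and a February 29 start that rolls back to February 28; `obligation_end` and the dates are hypothetical, and the NDA's own wording controls.

```python
from datetime import date


def obligation_end(disclosure: date, termination: date, years: int) -> date:
    """End date counted from the later of disclosure and termination."""
    start = max(disclosure, termination)
    try:
        return start.replace(year=start.year + years)
    except ValueError:
        # Assumption: a Feb 29 start maps to Feb 28 in a non-leap year.
        return start.replace(year=start.year + years, day=28)


print(obligation_end(date(2024, 3, 1), date(2025, 6, 30), 3))  # 2028-06-30
```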

## Notes

- If the document is not actually an NDA (e.g., it is labeled as an NDA but contains substantive commercial terms), immediately flag it as RED and recommend full contract review instead
- For NDAs that are part of a larger agreement (e.g., confidentiality section in an MSA), note that the broader agreement context may affect the analysis
- Always note that this is a screening tool and that counsel should review any items the user is uncertain about
