---
name: vendor-check
description: Check the status of existing agreements with a vendor across all connected systems (CLM, CRM, email, document storage, and chat), with gap analysis and upcoming deadlines. Use when onboarding or renewing a vendor, when you need a consolidated view of what's signed and what's missing (MSA, DPA, SOW), or when checking for approaching expirations and surviving obligations.
argument-hint: "[vendor name]"
---

# /vendor-check -- Vendor Agreement Status

> If you see unfamiliar placeholders or need to check which tools are connected, see [CONNECTORS.md](../../CONNECTORS.md).

Check the status of existing agreements with a vendor across all connected systems and produce a consolidated view of the legal relationship.

**Important**: This command assists with legal workflows but does not provide legal advice. Agreement status reports should be verified against original documents by qualified legal professionals.

## Invocation

```
/vendor-check [vendor name]
```

If no vendor name is provided, prompt the user to specify which vendor to check.

## Workflow

### Step 1: Identify the Vendor

Accept the vendor name from the user. Handle common variations:
- Full legal name vs. trade name (e.g., "Alphabet Inc." vs. "Google")
- Abbreviations (e.g., "AWS" vs. "Amazon Web Services")
- Parent/subsidiary relationships

Ask the user to clarify if the vendor name is ambiguous.
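
The matching logic can be sketched as normalization followed by an alias lookup. This is a minimal sketch, assuming a small hand-written alias table and suffix list; `ALIASES`, `SUFFIXES`, `normalize`, and `resolve_vendor` are hypothetical names, not part of any connector API.

```python
import re

# Hypothetical alias table: normalized name -> candidate legal entities.
# Assumption: a real table would be built from CLM or CRM vendor records.
ALIASES = {
    "aws": ["Amazon Web Services, Inc."],
    "amazon web services": ["Amazon Web Services, Inc."],
    "google": ["Google LLC", "Alphabet Inc."],
}

# Assumption: a short, non-exhaustive list of corporate suffixes.
SUFFIXES = {"inc", "llc", "ltd", "corp", "gmbh"}


def normalize(name):
    """Lowercase, replace punctuation with spaces, drop trailing suffixes."""
    words = re.sub(r"[^\w\s]", " ", name.lower()).split()
    while words and words[-1] in SUFFIXES:
        words.pop()
    return " ".join(words)


def resolve_vendor(name):
    """Return (candidate entities, needs_clarification)."""
    name = name.strip()
    # Names missing from the table are searched exactly as typed.
    candidates = ALIASES.get(normalize(name), [name])
    if name in candidates:
        # The user typed an exact legal name, so there is nothing to ask.
        return [name], False
    return candidates, len(candidates) > 1
```

In this sketch, "AWS" resolves to a single entity, while "Google" returns two candidates and should trigger a clarifying question.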

### Step 2: Search Connected Systems

Search for the vendor across all available connected systems, in priority order:

#### CLM (Contract Lifecycle Management) -- If Connected
Search for all contracts involving the vendor:
- Active agreements
- Agreements that expired in the last 3 years
- Agreements in negotiation or pending signature
- Amendments and addenda

#### CRM -- If Connected
Search for the vendor/account record:
- Account status and relationship type
- Associated opportunities or deals
- Contact information for the vendor's legal/contracts team

#### Email -- If Connected
Search for recent relevant correspondence:
- Contract-related emails (last 6 months)
- NDA or agreement attachments
- Negotiation threads

#### Documents (e.g., Box, Egnyte, SharePoint) -- If Connected
Search for:
- Executed agreements
- Redlines and drafts
- Due diligence materials

#### Chat (e.g., Slack, Teams) -- If Connected
Search for recent mentions:
- Contract requests involving this vendor
- Legal questions about the vendor
- Relevant team discussions (last 3 months)
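
The priority order and lookback windows above can be captured in a small search plan. This is a rough sketch, assuming the windows are counted in calendar months and that CRM and document searches have no date limit; `SOURCES`, `months_before`, and `search_plan` are hypothetical names.

```python
import calendar
from datetime import date

# (source, lookback in months), listed in priority order.
# The CLM window limits expired agreements only.
# Assumption: None means the source is searched without a date limit.
SOURCES = [
    ("CLM", 36),
    ("CRM", None),
    ("Email", 6),
    ("Documents", None),
    ("Chat", 3),
]


def months_before(day, months):
    """Step back whole calendar months, clamping to the month's last day."""
    year, month0 = divmod(day.year * 12 + (day.month - 1) - months, 12)
    last_day = calendar.monthrange(year, month0 + 1)[1]
    return date(year, month0 + 1, min(day.day, last_day))


def search_plan(connected, today):
    """Return (source, earliest date or None) for each connected source."""
    return [
        (name, months_before(today, months) if months else None)
        for name, months in SOURCES
        if name in connected
    ]
```

Clamping matters at month ends: three months before May 31, 2025 becomes February 28, 2025 rather than an invalid date.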

### Step 3: Compile Agreement Status

For each agreement found, report:

| Field | Details |
|-------|---------|
| **Agreement Type** | NDA, MSA, SOW, DPA, SLA, License Agreement, etc. |
| **Status** | Active, Expired, In Negotiation, Pending Signature |
| **Effective Date** | When the agreement started |
| **Expiration Date** | When it expires or renews |
| **Auto-Renewal** | Yes/No, with renewal term and notice period |
| **Key Terms** | Liability cap, governing law, termination provisions |
| **Amendments** | Any amendments or addenda on file |
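
One way to hold these fields is a simple record that also derives the last day to give non-renewal notice. This is a sketch, assuming the notice period is counted in calendar days back from the expiration date (the contract's own notice clause controls); the `Agreement` class and its field names are hypothetical.

```python
from dataclasses import dataclass, field
from datetime import date, timedelta
from typing import Optional


@dataclass
class Agreement:
    """Hypothetical record mirroring the fields in the status table."""

    agreement_type: str            # NDA, MSA, SOW, DPA, SLA, ...
    status: str                    # Active, Expired, In Negotiation, Pending Signature
    effective: Optional[date] = None
    expires: Optional[date] = None
    auto_renews: bool = False
    renewal_term_months: Optional[int] = None
    notice_days: Optional[int] = None
    key_terms: dict = field(default_factory=dict)
    amendments: list = field(default_factory=list)

    def notice_deadline(self):
        """Last day to give non-renewal notice, or None if it cannot be computed."""
        if not self.auto_renews or self.expires is None or self.notice_days is None:
            return None
        # Assumption: calendar days, counted back from the expiration date.
        return self.expires - timedelta(days=self.notice_days)
```

Under that assumption, an auto-renewing MSA that expires on December 31, 2025 with a 60-day notice period has a notice deadline of November 1, 2025.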

### Step 4: Gap Analysis

Identify which agreements exist and which might be missing:

```
## Agreement Coverage

[CHECK] NDA -- [status]
[CHECK/MISSING] MSA -- [status or "Not found"]
[CHECK/MISSING] DPA -- [status or "Not found"]
[CHECK/MISSING] SOW(s) -- [status or "Not found"]
[CHECK/MISSING] SLA -- [status or "Not found"]
[CHECK/MISSING] Insurance Certificate -- [status or "Not found"]
```

Flag any missing agreements that the relationship type may require (e.g., there is an MSA but no DPA, and the vendor handles personal data).
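
The coverage checklist and the MSA/DPA rule can be sketched as below. This assumes search results are reduced to a mapping from agreement type to status; `coverage_lines` and `flag_gaps` are hypothetical names, and only the one example rule is encoded.

```python
EXPECTED = ["NDA", "MSA", "DPA", "SOW(s)", "SLA", "Insurance Certificate"]


def coverage_lines(found):
    """Render one checklist line per expected agreement type."""
    return [
        f"[CHECK] {kind} -- {found[kind]}" if kind in found
        else f"[MISSING] {kind} -- Not found"
        for kind in EXPECTED
    ]


def flag_gaps(found, handles_personal_data):
    """Return gaps implied by the relationship type."""
    flags = []
    if handles_personal_data and "MSA" in found and "DPA" not in found:
        flags.append("MSA on file but no DPA; vendor handles personal data")
    return flags
```

Keeping the checklist separate from the rules lets the report list everything that is missing while flagging only the gaps that matter for this relationship.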

### Step 5: Generate Report

Output a consolidated report:

```
## Vendor Agreement Status: [Vendor Name]

**Search Date**: [today's date]
**Sources Checked**: [list of systems searched]
**Sources Unavailable**: [list of systems not connected, if any]

## Relationship Overview

**Vendor**: [full legal name]
**Relationship Type**: [vendor/partner/customer/etc.]
**CRM Status**: [if available]

## Agreement Summary

### [Agreement Type 1] -- [Status]
- **Effective**: [date]
- **Expires**: [date] ([auto-renews / does not auto-renew])
- **Key Terms**: [summary of material terms]
- **Location**: [where the executed copy is stored]

### [Agreement Type 2] -- [Status]
[etc.]

## Gap Analysis

[What's in place vs. what may be needed]

## Upcoming Actions

- [Any approaching expirations or renewal deadlines]
- [Required agreements not yet in place]
- [Amendments or updates that may be needed]

## Notes

[Any relevant context from email/chat searches]
```
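
As an illustration of filling in the template, the sketch below renders the report header and one agreement entry. It assumes each agreement is a plain dictionary and that unknown values print as "Unknown" rather than being guessed; the function names and dictionary keys are hypothetical.

```python
from datetime import date


def render_header(vendor, today, checked, unavailable):
    """Render the title and source lines of the report."""
    return "\n".join([
        f"## Vendor Agreement Status: {vendor}",
        "",
        f"**Search Date**: {today.isoformat()}",
        f"**Sources Checked**: {', '.join(checked) or 'None'}",
        f"**Sources Unavailable**: {', '.join(unavailable) or 'None'}",
    ])


def render_agreement(agreement):
    """Render one entry of the Agreement Summary section."""
    # Assumption: missing values are shown as "Unknown", never inferred.
    def get(key):
        return agreement.get(key) or "Unknown"

    renewal = {True: "auto-renews", False: "does not auto-renew"}.get(
        agreement.get("auto_renews"), "renewal terms unknown"
    )
    return "\n".join([
        f"### {get('type')} -- {get('status')}",
        f"- **Effective**: {get('effective')}",
        f"- **Expires**: {get('expires')} ({renewal})",
        f"- **Key Terms**: {get('key_terms')}",
        f"- **Location**: {get('location')}",
    ])


# Usage with a hypothetical vendor.
header = render_header("Example Vendor", date(2025, 10, 1), ["CLM", "Email"], [])
```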

### Step 6: Handle Missing Sources

If key systems are not connected via MCP:

- **No CLM**: Note that no CLM is connected. Suggest the user check their CLM manually. Report what was found in other systems.
- **No CRM**: Skip CRM context. Note the gap.
- **No Email**: Note that email was not searched. Suggest the user search their email for "[vendor name] agreement" or "[vendor name] NDA".
- **No Documents**: Note that document storage was not searched.

Always state clearly which sources were checked and which were not, so the user knows how complete the report is.
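
A minimal sketch of this bookkeeping splits the sources into checked and unavailable and attaches a note to each gap. The message wording, the generic fallback for sources without a specific note, and the name `source_coverage` are assumptions for illustration.

```python
ALL_SOURCES = ["CLM", "CRM", "Email", "Documents", "Chat"]

# Hypothetical wording; {vendor} is filled in per report.
MISSING_NOTES = {
    "CLM": "No CLM is connected. Check your CLM manually.",
    "CRM": "CRM context was skipped.",
    "Email": 'Email was not searched. Try "{vendor} agreement" or "{vendor} NDA".',
    "Documents": "Document storage was not searched.",
}


def source_coverage(connected, vendor):
    """Return (checked sources, unavailable sources, one note per gap)."""
    checked = [s for s in ALL_SOURCES if s in connected]
    unavailable = [s for s in ALL_SOURCES if s not in connected]
    notes = [
        # Assumption: sources without a specific note get a generic one.
        MISSING_NOTES.get(s, s + " was not searched.").format(vendor=vendor)
        for s in unavailable
    ]
    return checked, unavailable, notes
```

The first two return values map onto the **Sources Checked** and **Sources Unavailable** lines of the report.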

## Notes

- If no agreements are found in any connected system, say so clearly and ask the user whether agreements are stored elsewhere
- For vendor groups (e.g., a vendor with multiple subsidiaries), ask whether the user wants to check a specific entity or the entire group
- Flag expired agreements that may still carry surviving obligations (confidentiality, indemnification, etc.)
- If an agreement expires within 90 days, highlight it prominently
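
The expiration and surviving-obligation checks can be sketched together. This assumes the 90-day window is inclusive and counted in calendar days, and that surviving clauses have already been read from the agreement; `expiry_alert` and its parameters are hypothetical.

```python
from datetime import date

EXPIRY_WINDOW_DAYS = 90  # Assumption: inclusive, calendar days.


def expiry_alert(name, expires, today, surviving_clauses=()):
    """Return an alert string for one agreement, or None if none is needed."""
    if expires is None:
        return None  # No known expiration date to compare against.
    days_left = (expires - today).days
    if days_left < 0:
        # Expired: alert only when obligations may outlast the term.
        if surviving_clauses:
            return f"{name}: expired, may still carry {', '.join(surviving_clauses)}"
        return None
    if days_left <= EXPIRY_WINDOW_DAYS:
        return f"{name}: expires in {days_left} days"
    return None


# Usage with a hypothetical agreement.
alert = expiry_alert("MSA", date(2025, 12, 31), today=date(2025, 10, 2))
```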
